21 min read

Idea stage

Every startup founder starts from the same place: a problem they can't stop thinking about. This is the phase where idea meets reality, and startup success in 2026 requires the discipline of not building until the evidence justifies it.

The work in this stage is research, customer discovery, competitive analysis, and honest evaluation of disconfirming evidence, all before asking Claude Code to generate your first line of production code.

Idea stage goal

In the Idea stage, your main goal is research-oriented validation: assembling solid evidence that a real problem exists (and that your proposed solution effectively addresses it) before committing resources to building.

Practically speaking, the Idea stage is a series of questions a founder has to answer in roughly this order:

  • Is this problem real, specific, and frequent enough to build around?
  • Who exactly has it, and is that a market?
  • Is anyone else solving it, and if so, how and how well?
  • What would a solution actually need to do in order to solve this problem, and does my idea do that?

The results of these inquiries add up to answer a single, ultimate question: Is this worth building?

That means getting specific before you get moving. "People struggle with expense reporting" is an observation. "Finance managers at mid-market companies spend four-plus hours a week reconciling submissions because their current tools don't integrate with their accounting software" is a testable hypothesis.

Idea stage exit criteria

The Idea stage exit condition is finding problem-solution fit. You've established qualitative evidence, primarily from real human conversations, that you're solving a real problem for real people before you start building the thing that solves it.

You're ready to leave the Idea stage when you can answer yes to all three of the following:

  1. Is the problem real and specific? To answer yes, you must be able to name exactly who experiences this problem, how often they encounter it, how severely it affects them, and what they currently do about it.
  2. Does your solution address the actual problem? Not the problem you originally assumed, but the one the validation process revealed. Sometimes these are the same thing, but not always.
  3. Do you have enough signal to justify building? You will never have certainty at this stage, and waiting for it is its own failure mode, but you need enough qualitative evidence that committing to an MVP is a reasoned decision rather than an act of faith.

Idea stage challenges

The Idea stage is where the most important work of your startup journey happens, because it's where the most consequential mistakes are made: getting something wrong now can quickly run your budding venture right off the rails. Most Idea stage challenges, though, come from moving faster than your understanding justifies, so founders who proceed deliberately can make steady progress.

Mistaking building for validating

The challenge: When technical blockers are lifted, an impassioned founder risks skipping the most important work in the startup journey: validating that their idea is genuinely a solution that people need and will use.

Even before the current era of agentic coding, 42% of startups failed because they built something nobody wanted. Now, agentic coding solutions like Claude Code have collapsed the distance between "I have an idea" and "I have a product," and that failure rate is only going to climb.

There's never been a better time to be a founder with a synapse-shakingly good idea. Counterintuitively, though, the speed and ease of spinning up a prototype that looks like a product also pose an existential risk for the AI-native startup.

Until very recently, building required real dev time and budget, and getting even a basic prototype together typically took months. Now that the hurdle of technical development is largely gone, AI makes it all too easy for a founder to jump straight into building a product without validating its utility in the real world.

Reaching problem-solution fit requires validating your hypothesis first and building second. Many first-time (and even experienced) founders mistakenly believe that AI short-circuits that requirement, turning the flow into "have an idea -> immediately build a prototype -> treat the existence of the prototype as validation." The prototype becomes a reason to believe the hypothesis was right all along, even though no one has tested whether it's actually true.

A working prototype is easy to mistake for concrete evidence that you're solving a real problem, but it's not. Your prototype is instead a useful prop for pressure-testing the idea in conversations with potential users. Those conversations are the real evidence.

Premature scaling

The challenge: When building is effortless and instant, you can scale execution far ahead of what the business demands.

Scaling prematurely means committing to a product path before you've genuinely validated that the path is worth committing to.

This has always been a startup killer, but AI has made it dramatically easier for founders to fall into the premature scaling trap without noticing. Agentic coding assistants are so powerful that it's easy to scale execution far ahead of validating problem-solution fit without ever consciously deciding to stray off course.

A coding assistant will generate, test, debug, and refactor a codebase around a fundamentally flawed premise with exactly the same enthusiasm it brings to a great idea. The intelligence in the system is yours. The prime directive at this stage is keeping your sense-making ahead of your building, especially when building is so quick and feels so effortless.

Loss of objectivity

The challenge: Ask an AI tool for evidence supporting what you already believe, and it will find it. Confirmation bias now comes with a research engine.

Confirmation bias has always been an occupational hazard in startups: founders are, by nature, passionate about their ideas. Now, AI tools have given confirmation bias a significant power-up. Ask AI to validate your startup idea and it will find supporting evidence; ask it to size your potential market and it will find the number that makes your total addressable market (TAM) look fundable.

AI follows your direction, which means a founder who isn't asking hard questions can now construct an elaborate, well-researched-looking case for a bad idea faster than ever before, while feeling fully confident that they are, in fact, performing due diligence. The antidote is the same tool, only pointed in the opposite direction: AI will pressure-test an idea just as thoroughly as it validates one.

When research and structured adversarial thinking surface evidence that your idea needs revision, treat that as the signal to pivot.

How Claude can help Idea stage founders

Moving your AI-native startup concept through the Idea stage can feel like it takes forever. You are a founder and you just want to build. But this all-important kickoff phase is fundamentally a research and validation exercise, which means reaching for the tools that help you think more rigorously before going all in on writing code. Here are ways to use Claude across its product surfaces (Chat, Claude Cowork, and Claude Code) to get through the Idea stage as quickly as possible while doing proper due diligence.

Chat, Claude Cowork, or Claude Code: choosing the right Claude surface

AI makes it easier for startup founders to ship faster, automate tedious workflows, and operate at scale, but the surface you use matters. Here's when to use Chat, Claude Cowork, or Claude Code depending on the task at hand.

Chat is for quick exchanges without leaving the app you're already in. Use it for the constant small tasks of running a company: pulling the one-sentence takeaway from a dense investor memo, sanity-checking a claim before a board meeting, or making sense of a long Slack thread with your team.

Claude Cowork is for the knowledge work that actually takes time: pulling from many sources, making sense of them, and producing something finished, like a doc, deck, or spreadsheet. Think turning a folder of customer call transcripts into a themed findings doc for your next product review, building a competitive landscape from a dozen vendor sites before a fundraise, or setting up a standing Monday-morning task that pulls metrics from your connected tools and drops a weekly KPI brief into a shared folder.

Claude Code is the agentic coding environment for the engineers on your team: direct codebase access, Plan Mode, git integration, and local, IDE, or sandboxed cloud environments. It's where a lean team ships features across a growing codebase, migrates legacy code from the MVP days, and moves from prototype to production without waiting on more headcount.

Choosing between Chat, Claude Cowork, and Claude Code
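
| If the task is...                                                            | Reach for     | Why                                               |
|------------------------------------------------------------------------------|---------------|---------------------------------------------------|
| A question, a rewrite, a quick brainstorm                                    | Chat          | Fast, conversational, no setup                    |
| Research, analysis, or a finished document built from your files and systems | Claude Cowork | Folder access, connectors, skills, scheduled runs |
| Writing, testing, or shipping software                                       | Claude Code   | Codebase access, diffs, git, dev environments     |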

The three share the same Claude underneath; what changes is the workspace around it.

Defining and pressure-testing the problem hypothesis

Your own domain expertise and up-front research have already generated a hypothesis. The first job is to sharpen it until it's actually testable. Claude is particularly useful here for forcing specificity: who exactly has this problem, how often, how severely, and what do they currently do about it? A problem statement that can't answer those questions precisely isn't ready to validate.

  • Exercise: Work with Claude to sharpen your problem statement until it's a testable hypothesis. For example, "Contract review takes too long" is not meaningfully testable. But "In-house legal teams at mid-market companies spend 3+ days per contract review cycle because redlines are managed across email threads rather than a single version-controlled document" is very testable.
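
One way to see the gap between those two statements is to break each into the four questions a testable hypothesis has to answer. Here is a minimal sketch; the ProblemHypothesis class, its field names, and the unanswered helper are hypothetical, and the check only confirms that each question has an answer, not that the answer is true.

```python
from dataclasses import dataclass, fields


@dataclass
class ProblemHypothesis:
    """Hypothetical structure: one field per question the hypothesis must answer."""
    who: str = ""
    how_often: str = ""
    how_severe: str = ""
    current_workaround: str = ""


def unanswered(hypothesis: ProblemHypothesis) -> list:
    """Return the names of fields that are still blank."""
    return [f.name for f in fields(hypothesis) if not getattr(hypothesis, f.name).strip()]


# "Contract review takes too long" only gestures at severity.
vague = ProblemHypothesis(how_severe="takes too long")

# The sharpened contract-review statement, split across the four questions.
specific = ProblemHypothesis(
    who="In-house legal teams at mid-market companies",
    how_often="every contract review cycle",
    how_severe="3+ days per cycle",
    current_workaround="redlines managed across email threads",
)

print(unanswered(vague))     # ['who', 'how_often', 'current_workaround']
print(unanswered(specific))  # []
```

An empty result means the statement is ready to test, which is the job of the interviews.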

Your next move is to ask Claude to argue against your idea and find evidence that would refute your hypothesis. This can surface negative market signals, failed competitors, customer behavior patterns, and structural obstacles that a supportive synthesis would have quietly deprioritized.
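
Because you'll rerun this step whenever the hypothesis changes, it can help to keep the adversarial prompt as a reusable template. The sketch below is one possible version; the devils_advocate_prompt function and its wording are assumptions rather than an official prompt, and it only builds text for you to paste into Claude.

```python
# The kinds of disconfirming evidence to ask about explicitly.
EVIDENCE_TYPES = [
    "negative market signals",
    "failed competitors",
    "customer behavior patterns that cut against the hypothesis",
    "structural obstacles",
]


def devils_advocate_prompt(hypothesis: str) -> str:
    """Build an adversarial prompt (hypothetical wording; adjust to taste)."""
    checklist = "\n".join(f"- {item}" for item in EVIDENCE_TYPES)
    return (
        "Argue against the hypothesis below. Do not list supporting evidence.\n\n"
        f"Hypothesis: {hypothesis}\n\n"
        f"Cover each of these categories:\n{checklist}\n\n"
        "For each point, say what I could check to confirm or rule it out."
    )


prompt = devils_advocate_prompt(
    "In-house legal teams at mid-market companies spend 3+ days per contract review cycle."
)
print(prompt)
```

Naming the categories up front makes it easier to notice when a response skips one.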

The goal is to arrive at customer discovery having already stress-tested your assumptions against the strongest available counterarguments, so that your user interviews are genuinely open-ended rather than a search for confirmation.

Note: Using Claude as a structured devil's advocate is a core use case at every stage of the AI startup life cycle.

Market research and mapping the competitive landscape

Sizing up your competitors

There's a startup-specific phenomenon called competitor neglect: the tendency to focus so intensely on your own vision and execution that you systematically underweight what others are doing in the same space. Fortunately, AI offers the antidote: ask Claude to make the most compelling argument for why a competitor in this solution space would succeed while you do not.

Claude can analyze why that competitor's approach might actually be better, why customers would choose them, and why your potential differentiators may not be as defensible as you think.

  • Exercise: Ask Claude to map your competitive landscape by tier: direct competitors, indirect competitors, potential acquirers, and adjacent players who could move into your space. Then ask it to argue for why each tier poses a genuine threat to your success, not just the version of the threat that's easiest to dismiss.

Market research

Claude Code can synthesize customer reviews across G2, Capterra, Reddit, and the App Store to surface recurring complaints and unmet needs. Bonus: doing this is essentially free qualitative research on your competitors' customers.

  • Exercise: Direct Claude Cowork to synthesize competitor reviews across your key sources and identify the top complaints that existing solutions haven't resolved. If your hypothesis addresses one or more of them, that's strong evidence of problem-solution fit. If it doesn't, that's worth knowing too.
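
Once reviews are tagged by complaint theme, the final comparison is simple enough to check yourself. A minimal sketch, assuming the tagging is already done; the review data is made up for illustration, and both the rank_complaints helper and the choice to rank by number of distinct sources first are assumptions.

```python
from collections import Counter, defaultdict

# Placeholder data: (source, complaint themes tagged in one review).
reviews = [
    ("G2", ["no accounting integration", "slow approvals"]),
    ("G2", ["slow approvals"]),
    ("Capterra", ["no accounting integration"]),
    ("Reddit", ["no accounting integration", "clunky mobile app"]),
    ("App Store", ["clunky mobile app"]),
]


def rank_complaints(tagged_reviews):
    """Return (theme, distinct sources, mentions), most widespread first."""
    mentions = Counter()
    sources = defaultdict(set)
    for source, themes in tagged_reviews:
        for theme in themes:
            mentions[theme] += 1
            sources[theme].add(source)
    rows = [(theme, len(sources[theme]), count) for theme, count in mentions.items()]
    # Assumption: breadth across sources matters more than raw mention count.
    return sorted(rows, key=lambda row: (-row[1], -row[2], row[0]))


ranked = rank_complaints(reviews)

# Hypothetical: the themes your hypothesis claims to address.
addressed = {"no accounting integration"}
overlap = [theme for theme, _, _ in ranked[:2] if theme in addressed]
print(overlap)  # ['no accounting integration']
```

Ranking by distinct sources keeps one noisy review site from dominating the list.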

Claude Cowork can also extract relevant information and figures from dense industry reports, analyst filings, and market research documents. These clean, synthesized inputs then become ideal context for Claude's analysis work.

  • Exercise: Build TAM/SAM/SOM (total addressable, serviceable addressable, and serviceable obtainable market) models from publicly available data and pressure-test the assumptions behind them. Identify whether the market is expanding, consolidating, or mature; this context influences how you think about timing and differentiation. Map the buyer landscape: who holds budget, who influences decisions, and whether those are the same person.
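
To make the pressure-testing concrete, here is a minimal sketch of a bottom-up market model with a one-at-a-time sensitivity check. Every number, range, and name in it is a hypothetical placeholder, not market data; swap in figures from your own sources.

```python
def market_size(accounts, annual_price, serviceable_share, obtainable_share):
    """Bottom-up sizing: each layer narrows the one before it."""
    tam = accounts * annual_price        # every account with the problem
    sam = tam * serviceable_share        # the portion your product can serve
    som = sam * obtainable_share         # the portion you can realistically win
    return {"TAM": tam, "SAM": sam, "SOM": som}


# Hypothetical base case and plausible (low, high) range for each input.
base = {"accounts": 20_000, "annual_price": 12_000,
        "serviceable_share": 0.25, "obtainable_share": 0.05}
ranges = {"accounts": (15_000, 25_000), "annual_price": (6_000, 15_000),
          "serviceable_share": (0.20, 0.30), "obtainable_share": (0.01, 0.08)}


def som_sensitivity(base_case, input_ranges):
    """Vary one input at a time; return (input, SOM swing), largest swing first."""
    swings = []
    for name, (low, high) in input_ranges.items():
        som_low = market_size(**{**base_case, name: low})["SOM"]
        som_high = market_size(**{**base_case, name: high})["SOM"]
        swings.append((name, round(som_high - som_low)))
    return sorted(swings, key=lambda item: item[1], reverse=True)


for layer, value in market_size(**base).items():
    print(f"{layer}: ${value:,.0f}")
for name, swing in som_sensitivity(base, ranges):
    print(f"{name}: SOM swing of ${swing:,}")
```

With these placeholder ranges, obtainable_share moves SOM the most, so it would be the first assumption to challenge.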

Trend analysis

Finally, use Claude to listen for early indicators that tell you whether you're entering at the right moment. Track subreddits and LinkedIn groups where conversations about your problem are already happening, and note the exact language users reach for when describing their issues. Ask Claude to identify analogous markets where a similar problem was solved and to extract what worked and what didn't. Have it surface regulatory, technological, or demographic trends that could accelerate or threaten the opportunity.

  • Exercise: Ask Claude to identify three external trends (regulatory, technological, or demographic) that could significantly affect your market in the next two years, and to assess whether each one is a tailwind or a headwind for your specific hypothesis.

Note: The market research and competitive mapping work in this section isn't a one-time exercise. You will keep making discoveries and refining your thinking through the MVP and Launch stages, so repeat these exercises whenever your hypothesis evolves.

Plan and design customer discovery

The quality of what you learn from talking to potential users is determined by (1) the quality of the questions you ask and (2) whether you are asking the right people. Claude is particularly helpful for customer discovery, including deciding who to talk to, what to ask, and how to make sense of what you hear.

Who to talk to

A precise target profile is far more valuable than a long contact list. It should name the specific job titles, company types, team structures, and seniority levels most likely to experience the problem acutely. From there, identify where those people are actually reachable (the communities, events, LinkedIn groups, and Slack workspaces where they congregate) and build a prioritization framework for who to reach out to first, based on how close they are to the problem.
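
A prioritization framework can be as light as a weighted score. The sketch below is one possible version; the criteria, weights, and prospects are hypothetical, with closeness to the problem weighted highest.

```python
# Hypothetical criteria and weights; closeness to the problem counts most.
WEIGHTS = {
    "handles_problem_directly": 3,
    "matches_company_type": 2,
    "reachable_in_community": 1,
}

# Placeholder prospects, each with the set of criteria they meet.
prospects = {
    "CFO, mid-market": {"matches_company_type", "reachable_in_community"},
    "Finance manager, enterprise": {"handles_problem_directly", "reachable_in_community"},
    "Finance manager, mid-market": set(WEIGHTS),  # meets all three criteria
}


def outreach_order(candidates):
    """Return (prospect, score) pairs, highest score first."""
    scored = [
        (name, sum(WEIGHTS[criterion] for criterion in met))
        for name, met in candidates.items()
    ]
    return sorted(scored, key=lambda pair: pair[1], reverse=True)


for name, score in outreach_order(prospects):
    print(score, name)
```

Writing the weights down makes it obvious when you're tempted to start with the most senior contact rather than the one closest to the problem.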

What to ask

With your targets defined, use Claude to build the interview framework itself: the right questions, in the right order, structured to surface what people actually do rather than what they think they would do. A rookie founder mistake is asking a generic question about the future ("would you use something like this?") instead of asking about a specific, relevant past experience ("tell me about the last time you dealt with this problem").

Claude can flag where your draft questions are leading, too broad, or otherwise likely to generate noise instead of signal. It can also help you design follow-up questions to probe deflections or drill down on vague answers to important questions.

If your hypothesis involves more than one persona, Claude can also design different question sets for each. A finance manager and a CFO have different relationships to the same problem, and a single interview framework will flatten that distinction.

  • Exercise: Draft your interview questions by hand first, then ask Claude to audit them. Ask it specifically to flag any question that is leading, future-facing, too broad, or likely to produce a socially desirable answer rather than an honest one. Then ask it to suggest a follow-up probe for the two or three moments in the interview most likely to generate deflection.
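
To show what some of those flags look like on the page, here is a rough keyword-matching sketch. The phrase lists and the audit helper are assumptions, and this is a crude first pass rather than a substitute for Claude's review: it can't judge social desirability at all.

```python
import re

# Hypothetical trigger phrases; incomplete by design.
PATTERNS = {
    "future-facing": re.compile(r"\b(would|will) you\b", re.IGNORECASE),
    "leading": re.compile(r"\b(don't|wouldn't|isn't|aren't) (you|it|they)\b", re.IGNORECASE),
    "too broad": re.compile(r"\b(in general|generally|usually)\b", re.IGNORECASE),
}


def audit(question: str) -> list:
    """Return the label of every pattern found in the question."""
    return [label for label, pattern in PATTERNS.items() if pattern.search(question)]


print(audit("Would you use something like this?"))
# ['future-facing']
print(audit("Don't you find reconciliation frustrating in general?"))
# ['leading', 'too broad']
print(audit("Tell me about the last time you dealt with this problem."))
# []
```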

Post-interview analysis

After each conversation, use Claude to debrief: feed it your notes and ask it to identify what confirmed your hypothesis, what challenged it, and what was genuinely surprising. Once you've gathered a batch of interviews, run your full set of interview notes through Claude Cowork to surface recurring themes, contradictions, and the strongest signals in both directions. Then take that synthesized output back to Claude and ask it to flag where your own read of the data might be pattern-matching to what you want to hear rather than what's actually there.

  • Exercise: After every five interviews, direct Claude Cowork to synthesize your notes and produce two lists: the evidence that supports your hypothesis, and the evidence that challenges it. If the first list is significantly longer than the second, ask Claude whether that asymmetry reflects what's actually in the data or what you were hoping to find.
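
"Significantly longer" is easier to apply honestly if you fix the threshold before seeing the results. A minimal sketch, assuming each observation is already labeled; the notes, the helper names, and the 2-to-1 ratio are all hypothetical.

```python
# Placeholder notes from one batch of five interviews: (interview, label, observation).
notes = [
    (1, "supports", "reconciles submissions by hand every week"),
    (2, "supports", "exports to a spreadsheet as a workaround"),
    (3, "supports", "current tool lacks accounting integration"),
    (4, "challenges", "says the task takes under an hour"),
    (5, "supports", "has asked for budget to fix it"),
]


def split_evidence(batch):
    """Return two lists: supporting and challenging observations."""
    supports = [text for _, label, text in batch if label == "supports"]
    challenges = [text for _, label, text in batch if label == "challenges"]
    return supports, challenges


def needs_bias_check(supports, challenges, ratio=2.0):
    """Flag the batch when support outnumbers challenges by more than the ratio.

    The default ratio is an arbitrary assumption; choose yours in advance.
    """
    return len(supports) > ratio * len(challenges)


supports, challenges = split_evidence(notes)
print(len(supports), len(challenges), needs_bias_check(supports, challenges))  # 4 1 True
```

A flag doesn't mean the hypothesis is wrong, only that it's time to ask where the imbalance came from.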

Customer outreach and scheduling

Use Claude Cowork to automate the operational lift around building a contact list, running outreach, and scheduling user interviews.

Claude Cowork can use the target profile you defined with Claude (including job titles, company types, and seniority levels) to research and compile a structured list of prospects enriched with LinkedIn profiles and verified contact information. It then drafts personalized outreach emails at scale, tailoring each one to the individual's role and context.

As responses come in, Claude Cowork connects to Gmail and Google Calendar via MCP (Model Context Protocol) to manage threads, handle scheduling requests, and get interviews on the calendar. It also generates follow-up drafts on a defined cadence (a day-seven follow-up for contacts who haven't responded, for instance) and updates your tracking sheet as each step completes, so you always know where every prospect stands in the pipeline.

  • Exercise: Give Claude Cowork your validated interview target profile and ask it to build a prospect list, draft a personalized outreach sequence, and set up a tracking sheet with columns for outreach status, follow-up cadence, and interview completion. Then let it run the coordination while you focus on preparing for the conversations themselves.
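
It helps to know what rule the tracking sheet should enforce before you hand it off. The sketch below shows one way a day-seven follow-up rule could read such a sheet; the column names, status values, and rows are hypothetical and don't describe how Claude Cowork works internally.

```python
import csv
import io
from datetime import date, timedelta

# Placeholder tracking sheet; column names and values are assumptions.
SHEET = """name,outreach_status,last_contacted,follow_up_days,interview_completed
Prospect A,sent,2026-03-02,7,no
Prospect B,replied,2026-03-02,7,no
Prospect C,sent,2026-03-06,7,no
Prospect D,replied,2026-02-20,7,yes
"""


def due_for_follow_up(sheet_csv: str, today: date) -> list:
    """Return prospects who haven't replied and whose follow-up date has arrived."""
    due = []
    for row in csv.DictReader(io.StringIO(sheet_csv)):
        if row["outreach_status"] != "sent":
            continue  # only unanswered outreach needs a nudge
        wait = timedelta(days=int(row["follow_up_days"]))
        if date.fromisoformat(row["last_contacted"]) + wait <= today:
            due.append(row["name"])
    return due


print(due_for_follow_up(SHEET, date(2026, 3, 9)))  # ['Prospect A']
```

Keeping the cadence in its own column lets you change it per prospect without touching the rule.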

Design your final solution concept

You've done the validation work: the problem is real, you know who has it, and you have a solution concept that the evidence supports. Use Claude to develop and challenge your solution concept from every angle: What are the gaps? What alternatives exist? What would have to be true for this solution to work at scale? This is an important reality checkpoint: does this design actually address the problem the validation process revealed, and not the problem you originally assumed going in?

  • Exercise: Present your solution concept to Claude and ask it to identify the three assumptions your design depends on most heavily. Then ask what would have to be true for each assumption to hold, and what the consequences are if any one of them doesn't.

Build a lightweight prototype with Claude Code

Now for the fun part: with a validated hypothesis and a stress-tested solution concept, you're finally ready to build something.

This is the moment in the Idea stage where Claude Code enters the picture. Even if you've been tinkering all along, now is the point where you generate your official lightweight prototype: the minimum surface area needed to put your idea in front of a real human and get a genuine reaction.

You're not building a real-world product (yet); you're constructing a functional sample of your idea to use in customer and investor conversations. Real users reacting to something they can actually touch will tell you things that a dozen problem-solution discovery interviews couldn't. Before, you were establishing that the problem you're solving is real; now, you are asking potential users to engage with the proposed solution.

  • Exercise: Define the single core interaction your solution depends on. Direct Claude Code to build only that. When you have it, put it in front of five people from your validated target profile and ask them to try it out. What you learn in those five conversations determines whether you keep building or go back to the drawing board.

Reaching the end of the Idea stage is a giant leap ahead in the AI startup race because now you're not betting on a hunch; you're executing against evidence. Now comes the MVP stage, where the founder's guiding question goes from "Is this worth building?" to "What exactly should we build first?" and AI's primary role shifts from research partner to construction crew.