Launch stage

If the MVP stage was about proving your product deserves to exist, the Launch stage is about proving your business deserves to grow.

Launch stage goals

In the Launch stage, startup founders must turn early traction into a repeatable, sustainable growth engine. Beyond making your product production-ready, you must also harden the infrastructure underneath it while building an actual company around it.

Startups are naturally founder-centric during the Idea and MVP stages because those stages demand full situational awareness and tight feedback loops. In the Launch stage, though, founders who still try to personally hold every thread become the bottleneck. The goal isn't to remove yourself from the company, but to build operational systems that free your attention for the decisions only a founder can make.

Launch stage exit criteria

The Launch stage exit condition has three elements:

  1. Growth is repeatable and channel-driven. You're not just retaining users; you're acquiring them predictably through specific channels with understood unit economics: customer acquisition cost (CAC), customer lifetime value (LTV), and payback period are numbers you know and can defend.
  2. The product can handle production workloads. Infrastructure is hardened, security and compliance are in order, and reliability holds under real production conditions (not just the conditions you tested for).
  3. Operations run without founder bottlenecks. Processes exist and automation is in place. You are no longer the person personally handling support, triage, sprint planning, or reporting.
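
To make the first criterion concrete, here is a minimal sketch of per-channel unit economics, assuming a subscription product with constant monthly churn and a simple margin-based LTV. The function name, channel names, and all figures are hypothetical, and your own LTV model may need discounting or expansion revenue.

```python
# Hypothetical helper. Assumes flat monthly revenue and constant churn.
def unit_economics(spend, new_customers, monthly_revenue, gross_margin, monthly_churn):
    """Return CAC, LTV, and payback period (in months) for one channel."""
    cac = spend / new_customers                      # cost to acquire one customer
    monthly_margin = monthly_revenue * gross_margin  # gross profit per customer per month
    ltv = monthly_margin / monthly_churn             # expected lifetime is 1 / churn months
    payback_months = cac / monthly_margin            # months until CAC is recovered
    return {"cac": cac, "ltv": ltv, "payback_months": payback_months}


# Illustrative numbers only, not benchmarks.
channels = {
    "paid_search": unit_economics(12000, 40, 50, 0.8, 0.04),
    "referrals": unit_economics(3000, 30, 50, 0.8, 0.02),
}
for name, m in channels.items():
    print(f"{name}: CAC {m['cac']:.0f}, LTV {m['ltv']:.0f}, payback {m['payback_months']:.1f} months")
```

Computing these per channel rather than in aggregate matters because a blended average can hide a channel that never pays back.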

Launch stage challenges

Finding product-market fit is the hardest problem in the early startup lifecycle. Now, the founder's challenge becomes keeping it. The Launch stage is where companies that found real product traction may still fall apart if the organization that surrounds and supports the product can't keep up. These are the failure modes to watch for.

Technical debt comes due

The challenge: The MVP codebase built for speed and validation ran well enough to prove the product worked, but production traffic, new features, and growing complexity are now exposing the shortcuts.

At MVP, accumulating some technical debt was a reasonable tradeoff for velocity. In the Launch stage, that debt starts accruing interest, and the longer it goes unaddressed, the more expensive it is to fix.

The remedy is a systematic architectural audit to identify structural weaknesses, targeted refactoring to address the worst of them, and a meaningful expansion of test coverage so that the next round of feature work doesn't reintroduce the same problems.

The founder becomes the bottleneck

The challenge: At MVP, the founder being in every loop was an asset. At Launch, as support volume grows, product decisions stack up, and operational complexity multiplies, that same instinct becomes the constraint.

The transition from doing the work to designing the systems that do the work is one of the hardest shifts in the startup lifecycle. Because there's rarely a clear moment when it happens, you risk missing it entirely and staying in builder mode while the organization stalls around you. Telltale signs include one-hour decisions that wait a week for you to get to them, support requests that pile up because only you know the answer, and operational tasks that happen only when you personally remember to do them.

The remedy is a thorough audit of everything you're personally handling, from the smallest tasks to the highest-stakes decisions, to identify what can be systematized, what can be delegated, and what still merits founder time and attention.

Security and compliance are no longer deferrable

The challenge: Keeping security and compliance measures minimal was acceptable at MVP, but with real users, real data, and potentially enterprise contracts on the table, that approach becomes a liability.

At MVP, with a handful of beta users and no sensitive data in production, security vulnerabilities were largely theoretical risks. They become real exposure the moment your product enters production with real users depending on it. Likewise, compliance requirements that didn't apply to a prototype do apply once you're handling customer data, processing payments, or selling into regulated industries.

The remedy is to run a systematic security and compliance review before you reach production scale, not after, and to treat everything it surfaces as required remediation, not a suggestion, to complete before the next wave of users arrives.

Expansion before you're ready

The challenge: New markets and new funding look like growth opportunities. They can also be where product-market fit goes to die.

The initial traction you've built is real, but it's also specific to your early audience. Expanding too early into a market that's meaningfully different from your original one introduces new user behaviors, compliance requirements, payment infrastructure, and baseline expectations that your product wasn't designed around. Suddenly there are too many new variables and you lose the ability to interpret your own data clearly. You also run the risk of neglecting your original user base while chasing a new and unproven audience.
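
The sketch below shows how a new market can make your data ambiguous. It assumes two markets and made-up retention counts; the helper and scenario names are hypothetical. Two very different situations produce the same blended retention number.

```python
# Hypothetical helper. Each market maps to (retained_users, total_users).
def retention(markets):
    """Return blended retention and a per-market breakdown."""
    retained = sum(kept for kept, _ in markets.values())
    total = sum(size for _, size in markets.values())
    by_market = {name: kept / size for name, (kept, size) in markets.items()}
    return retained / total, by_market


# Illustrative counts only.
weak_new_market = {"original": (72, 120), "new": (16, 80)}  # stronger core, weaker new market
neglected_core = {"original": (60, 120), "new": (28, 80)}   # weaker core, stronger new market

for scenario in (weak_new_market, neglected_core):
    blended, by_market = retention(scenario)
    print(f"blended {blended:.0%}", {k: f"{v:.0%}" for k, v in by_market.items()})
```

Both scenarios blend to 44% retention, but the original market retains 60% in the first and 50% in the second. Only the per-market view tells you which problem you have.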

How Claude can help Launch stage founders

All three forms of Claude are in full use in the Launch stage, and they support each other: each tool produces outputs that become inputs for the other two. The results compound, so a founder using all three tools together gets more than each would deliver alone.

This is what makes the ultra-lean startup model structurally possible. When Claude Code builds the product, Claude Cowork builds the company around it, and Claude helps operationalize product and organizational knowledge, a small team can run like a company many times its size.

Remediate technical debt before it compounds

Your MVP codebase works, but it needs a systematic pass to find and fix any technical debt that could become a structural liability.

First, use Claude Code to run a full architectural audit: identify where the codebase is brittle, which shortcuts will become expensive to maintain, and where test coverage is thin enough that the next round of feature work will reintroduce the same problems.
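
One simple way to cross-check an audit is a churn-and-coverage heuristic: files that change often but have little test coverage tend to be the risky ones. This is a minimal sketch of that heuristic, not how Claude Code performs an audit; the function, scoring formula, file names, and numbers are all assumptions.

```python
# Hypothetical heuristic: risk = recent commits * untested fraction of the file.
def rank_hotspots(files):
    """Return file paths ordered from highest to lowest estimated risk."""
    def risk(f):
        return f["commits"] * (1 - f["coverage"])
    return [f["path"] for f in sorted(files, key=risk, reverse=True)]


# Illustrative data; in practice it could come from version control and a coverage report.
files = [
    {"path": "reports.py", "commits": 40, "coverage": 0.9},
    {"path": "billing.py", "commits": 30, "coverage": 0.2},
    {"path": "auth.py", "commits": 12, "coverage": 0.5},
]
print(rank_hotspots(files))  # ['billing.py', 'auth.py', 'reports.py']
```

The most frequently changed file ranks last here because it is well tested, which is the distinction the audit needs to draw.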

Then feed Claude Code's audit findings to Claude to triage and sequence the remediation work: what needs to be fixed before the next release, what can wait a sprint, and what is acceptable ongoing debt at your current stage. This is also the moment to document the architectural decisions you made during the MVP stage (the ones that lived in your head because there was no time to write them down). Getting them into a CLAUDE.md file now means every future Claude Code session starts from a shared understanding of how the system was designed and why.
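
A consistent shape makes those decisions easier to write down. As a minimal sketch, the snippet below renders a list of decisions as a Markdown section you could paste into CLAUDE.md. The field names, headings, and sample decision are assumptions for illustration, not a required format.

```python
# Hypothetical layout: one short entry per architectural decision.
def render_decisions(decisions):
    """Return a Markdown section describing each decision and its rationale."""
    lines = ["## Architectural decisions", ""]
    for d in decisions:
        lines += [
            f"### {d['title']}",
            f"- Decision: {d['decision']}",
            f"- Why: {d['why']}",
            f"- Revisit when: {d['revisit_when']}",
            "",
        ]
    return "\n".join(lines)


# Made-up example decision.
decisions = [{
    "title": "Background jobs",
    "decision": "Run jobs in the web process instead of a separate queue.",
    "why": "Low volume at MVP; one less service to operate.",
    "revisit_when": "Jobs start delaying user-facing requests.",
}]
print(render_decisions(decisions))
```

The "revisit when" line records the condition under which an acceptable shortcut stops being acceptable.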

  • Exercise: Direct Claude Code to audit your MVP codebase and produce a prioritized list of structural weaknesses, test coverage gaps, and refactoring candidates. Then feed that list to Claude and ask it to sequence the remediation work across your next several sprints: significant issues to address first, work that can be handled in parallel with feature development, and work that can wait.
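
The three buckets in this exercise can be sketched as explicit rules, which gives you something to compare Claude's sequencing against. The 1 to 5 impact scale, the thresholds, and the sample findings are hypothetical and should be tuned to your situation.

```python
from dataclasses import dataclass


@dataclass
class Finding:
    name: str
    impact: int       # assumed scale: 1 (cosmetic) to 5 (critical)
    effort_days: int  # rough estimate of the fix


def sequence(findings):
    """Sort findings into three buckets, highest impact and lowest effort first."""
    plan = {"fix_first": [], "in_parallel": [], "can_wait": []}
    for f in sorted(findings, key=lambda item: (-item.impact, item.effort_days)):
        if f.impact >= 4:                           # assumed threshold for "significant"
            plan["fix_first"].append(f.name)
        elif f.impact >= 2 and f.effort_days <= 3:  # small enough to ride along with features
            plan["in_parallel"].append(f.name)
        else:
            plan["can_wait"].append(f.name)
    return plan


# Illustrative findings only.
plan = sequence([
    Finding("inconsistent naming", 1, 2),
    Finding("no tests on billing", 5, 4),
    Finding("duplicated validation logic", 3, 2),
])
print(plan)
```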

Build the systems that replace founder attention

To build systems that free you for the work only a founder can do, you first need to know exactly where your attention is going. Use Claude Cowork to run a structured audit of your current operational load, documenting every recurring task, every decision that lands on your desk, and every workflow that happens only because you personally remember to do it. Then have Claude Cowork sort this inventory into what can be automated entirely, what needs a human but not necessarily you, and what requires founder judgment.
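
As a minimal sketch of that sorting step, assume each task is tagged with two yes-or-no questions and a weekly time cost. The fields, rules, and sample tasks are hypothetical and are not how Claude Cowork categorizes work; they show one way to see how many hours each category holds.

```python
from collections import defaultdict
from dataclasses import dataclass


@dataclass
class Task:
    name: str
    hours_per_week: float
    rule_based: bool   # assumed tag: can the steps be written as fixed rules?
    high_stakes: bool  # assumed tag: strategic or hard to reverse?


def categorize(task):
    """High-stakes work stays with the founder even if it follows rules."""
    if task.high_stakes:
        return "founder"
    return "automate" if task.rule_based else "delegate"


def hours_by_category(tasks):
    """Total the weekly hours that fall into each category."""
    totals = defaultdict(float)
    for task in tasks:
        totals[categorize(task)] += task.hours_per_week
    return dict(totals)


# Illustrative inventory only.
inventory = [
    Task("compile weekly report", 2, rule_based=True, high_stakes=False),
    Task("answer support email", 6, rule_based=False, high_stakes=False),
    Task("set pricing", 1, rule_based=False, high_stakes=True),
]
print(hours_by_category(inventory))
```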

Once the audit is complete, use Claude Cowork to design the workflow logic for the automation candidates: what triggers each workflow, what the decision rules are, what the output looks like, and where it goes when it's done.
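
Those four questions map naturally onto a small data structure. The sketch below is an illustration, not a Claude Cowork API: the Workflow class, the event fields, the seven-day rule, and the destination name are all assumptions.

```python
from dataclasses import dataclass
from typing import Callable


@dataclass
class Workflow:  # hypothetical structure
    trigger: str                     # which event type starts it
    applies: Callable[[dict], bool]  # the decision rule
    render: Callable[[dict], str]    # what the output looks like
    destination: str                 # where the output goes


def run(workflows, event):
    """Return (destination, message) for every workflow the event activates."""
    return [
        (w.destination, w.render(event))
        for w in workflows
        if w.trigger == event["type"] and w.applies(event)
    ]


# Made-up workflow: flag invoices that are at least a week late.
overdue_invoice = Workflow(
    trigger="invoice_overdue",
    applies=lambda e: e["days_late"] >= 7,
    render=lambda e: f"Invoice {e['id']} is {e['days_late']} days late",
    destination="finance-queue",
)
print(run([overdue_invoice], {"type": "invoice_overdue", "id": "A1", "days_late": 9}))
```

If you can't fill in all four fields for a task, it probably isn't ready to be automated yet.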

Make security and compliance a product workstream

First, assess your current status by using Claude Code to scan your codebase against the specific compliance frameworks and standards your target market requires (such as SOC 2, GDPR, or HIPAA). The scan surfaces both vulnerabilities and compliance gaps. Feed those findings to Claude to prioritize the remediation work and design the controls, audit logging, and access management that enterprise buyers will ask for before they sign.
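
To illustrate one such control, here is a minimal sketch of a hash-chained audit log, where each entry's hash depends on the previous one so that edits to earlier records become detectable. The record fields, function names, and in-memory list are assumptions, and this alone does not satisfy any particular framework.

```python
import hashlib
import json


def _digest(previous_hash, record):
    # Sorted keys give the same serialization for the same record.
    payload = previous_hash + json.dumps(record, sort_keys=True)
    return hashlib.sha256(payload.encode("utf-8")).hexdigest()


def append_entry(log, actor, action, resource, timestamp):
    """Append a record (hypothetical fields) chained to the previous entry."""
    previous_hash = log[-1]["hash"] if log else ""
    record = {"actor": actor, "action": action, "resource": resource, "at": timestamp}
    log.append({"record": record, "hash": _digest(previous_hash, record)})


def verify(log):
    """Recompute the chain and return False if any stored hash no longer matches."""
    previous_hash = ""
    for entry in log:
        if entry["hash"] != _digest(previous_hash, entry["record"]):
            return False
        previous_hash = entry["hash"]
    return True


audit_log = []
append_entry(audit_log, "alice", "read", "customer/42", "2025-01-01T09:00:00Z")
append_entry(audit_log, "bob", "export", "customer/42", "2025-01-01T09:05:00Z")
print(verify(audit_log))  # True
```

Someone with write access could still recompute the whole chain or drop the newest entries, so the latest hash would need to be stored somewhere they can't modify.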

Next, build the compliance workstream into your development cycle rather than running it as a one-time project, because compliance documentation needs continual maintenance. For founders approaching enterprise contracts or international markets, this is also when the Claude Code security scan can help you prepare for an independent security assessment.
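
One lightweight way to keep documentation current is a recurring check that flags anything past its review date. This is a minimal sketch; the document names, dates, and review intervals are hypothetical, and the real intervals should come from your own policies and frameworks.

```python
from datetime import date, timedelta


def overdue_reviews(documents, today):
    """Return the names of documents whose review interval has elapsed."""
    return [
        name
        for name, (last_reviewed, interval_days) in documents.items()
        if today - last_reviewed > timedelta(days=interval_days)
    ]


# Hypothetical registry: name -> (last reviewed, review interval in days).
documents = {
    "access-review": (date(2025, 1, 10), 90),
    "incident-response-plan": (date(2025, 3, 1), 365),
}
print(overdue_reviews(documents, date(2025, 6, 1)))  # ['access-review']
```

Running a check like this on a schedule, or failing a build when the list is non-empty, turns upkeep into part of the development cycle.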

  • Exercise: Run a Claude Code security and compliance scan against the specific frameworks your target market requires. Feed the output to Claude and ask it for two things: a prioritized security remediation sequence and a list of the documentation and controls you'll need to satisfy a prospective enterprise buyer's compliance review.

Stand up the product management processes you've been skipping

The Launch stage requires a set of lightweight, repeatable processes that start and run without founder intervention. Use Claude to design how your product timeline and work cycles will be structured, what a spec needs to include before Claude Code touches a feature, how bug reports get triaged and routed, and what your weekly metrics report covers and how it's distributed.
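
The spec requirement is easiest to enforce as a checklist that anyone can run. A minimal sketch follows, assuming a spec is stored as named text fields; the required field names and the sample spec are hypothetical.

```python
# Assumed minimum template; replace with the fields your team agrees on.
REQUIRED_FIELDS = ("problem", "proposed_change", "acceptance_criteria", "out_of_scope")


def missing_fields(spec):
    """Return required fields that are absent or blank."""
    return [field for field in REQUIRED_FIELDS if not spec.get(field, "").strip()]


# Made-up draft spec with one blank field and one missing field.
draft = {
    "problem": "Users can't export invoices.",
    "proposed_change": "Add a CSV export button.",
    "acceptance_criteria": " ",
}
print(missing_fields(draft))  # ['acceptance_criteria', 'out_of_scope']
```

A spec is ready to hand to Claude Code when the list comes back empty, so the gate no longer depends on your review.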

Once process design is done, use Claude Cowork to build and run the operational layer: scheduling sprint ceremonies, routing incoming bug reports to the right place, compiling weekly metrics from your connected data sources, and maintaining the feedback loop that keeps user signals flowing into product decisions.
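
The metrics compilation step can be sketched as a week-over-week summary. This assumes the values have already been pulled from your data sources into dictionaries; the function, metric names, and numbers are hypothetical.

```python
# Hypothetical formatter for a weekly metrics brief.
def weekly_brief(current, previous):
    """Return one line per metric with its change from the previous week."""
    lines = []
    for name, value in current.items():
        prior = previous.get(name)
        # No percentage change is defined when the prior value is missing or zero.
        change = f"{(value - prior) / prior:+.0%}" if prior else "n/a"
        lines.append(f"{name}: {value} ({change})")
    return lines


# Illustrative values only.
this_week = {"signups": 220, "open_tickets": 45, "enterprise_trials": 2}
last_week = {"signups": 200, "open_tickets": 50}
print("\n".join(weekly_brief(this_week, last_week)))
```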

  • Exercise: Ask Claude to design a lightweight product management operating system: a defined sprint cadence, a minimum spec template, a bug triage decision tree, and a weekly metrics brief that pulls from your actual data sources. Then set up Claude Cowork to run the system's recurring operational elements, like scheduling, routing, and report compilation, on schedule and without you.
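
A bug triage decision tree like the one in this exercise might look something like the sketch below. The report fields, priority labels, user-count threshold, and destinations are all assumptions to adapt to your product.

```python
# Hypothetical decision tree: checks run from most to least severe.
def triage(bug):
    """Return (priority, destination) for a bug report."""
    if bug.get("security") or bug.get("data_loss"):
        return "P0", "on-call"
    if bug.get("blocks_core_flow"):
        # A known workaround lowers the urgency by one level.
        if bug.get("workaround"):
            return "P2", "next-sprint"
        return "P1", "current-sprint"
    if bug.get("users_affected", 0) >= 10:  # assumed threshold
        return "P2", "next-sprint"
    return "P3", "backlog"


print(triage({"blocks_core_flow": True}))  # ('P1', 'current-sprint')
print(triage({"users_affected": 2}))       # ('P3', 'backlog')
```

Every branch ends in a destination, so no report has to wait for you to decide where it goes.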