17 min read

MVP stage

Plenty of founders treat the MVP stage as a construction phase, but it is still fundamentally an evidence-gathering exercise. The difference is that you are now gathering evidence about the solution instead of the problem space: specifically, whether a real, identifiable group of people finds it valuable enough to use it, return to it, pay for it, or tell others about it.

MVP stage goals

As the founder of an AI-native startup, you are now working to translate a validated problem into a product that people will actually use. This is not the full version with every roadmap feature. It is the smallest, most focused iteration of your idea that puts a working solution in front of real users and generates evidence of product-market fit.

At the same time, how you build now determines what's possible later. The MVP stage therefore has a second, equally important goal: moving fast without accruing the kind of technical debt that compounds and will haunt you the moment real users arrive in meaningful numbers.

And finally, investing in persistent context from day one is what keeps AI a force multiplier instead of a source of entropy. In an AI-native startup, your codebase is something you collaborate with AI on session after session, which makes legibility foundational. Founders who skip specs, architectural decisions, and context files (like CLAUDE.md) hit a predictable wall where every new session requires re-explaining the codebase and AI-generated changes drift from the original vision.

MVP stage exit criteria

The MVP stage exit condition is genuine evidence of product-market fit: proof that a specific, identifiable group of users has found the product valuable enough to return to it (retention), pay for it (revenue), or tell others about it (referral).

MVP stage challenges

In the MVP stage, a founder's prime directives are speed and judgment. The challenges here center on whether you can build the right thing, the right way, fast enough to matter, without cutting corners that will cost you later.

Agentic technical debt

The challenge: Because AI removes most of the natural bottlenecks that once controlled what reached production, speed comes easily. But when speed is the only variable founders factor into their MVP build, they risk accruing technical debt they'll struggle to pay off.

Some technical debt is appropriate at the MVP stage, with the understanding that it must be managed before scaling. Conventional debt builds gradually and can be cleared over time or in a dedicated sprint. Agentic technical debt, however, compounds.

Without specs and architectural constraints written down somewhere the AI can read, each session re-derives foundational decisions from scratch, and those decisions drift. You end up with a codebase that has no coherent mental model behind it, not because any single piece is bad, but because the pieces were never designed to fit together. The problem is real, and it tends to surface late.

Falling for false product-market fit

The challenge: AI tools can help you reach impressive early numbers, but those numbers do not guarantee that the market needs your product.

Early momentum is one of the most psychologically powerful experiences a founder can have. After weeks or months of validation work and careful, disciplined building, shipping a product feels like confirmation that you were right all along.

Agentic coding tools can help you reach this moment faster than ever before, but early traction is not the same as product-market fit. Launch energy comes from ephemeral sources, like your friends, prospective buyers at your investors' other portfolio companies, or a Hacker News headline that drives a spike. Unfortunately, none of these reliably predicts what happens at week six or week twelve, when that initial boost has faded.

Zero-friction scope creep

The challenge: When building feels effortless and is nearly free, there's always one more cool feature to add or one more edge case to handle. This scope creep can do more harm than good.

Scope creep has always been a startup risk. The difference now is that the traditional check against it, the real cost of engineering time, barely applies when adding a feature takes an afternoon instead of a sprint.

What makes this hard is that each individual addition is defensible. Of course the product should handle that edge case; of course users will want that workflow. These additions don't feel like scope creep in the moment because each one takes so little effort to build with agentic coding, but as your product sprawls beyond its original boundaries, you risk losing direction and momentum.

The antidote is a written scope definition, created before building begins, that describes what the product does, what it deliberately does not do, and the specific evidence from real users that would justify adding something new. This moves the decision point from "should we build this?" to "has a critical mass of users told us they can't get value from the product without this?"

Insecure by inexperience

The challenge: Founders using AI tools to rush applications to market without first understanding fundamental security principles end up exposing their users to preventable risks.

The hard truth is that agentic coding tools generate code that works, not code that is inherently secure. Functionality is easy to check, because either the feature works or it doesn't. Security vulnerabilities often stay invisible until they're exploited, which means there's no natural feedback loop to alert a first-time founder that something is wrong. Shipping a live MVP to real users, however, means real data, real exposure, and real consequences if something goes wrong.
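
To see why a vulnerability gives off no signal, consider a minimal sketch of SQL injection using Python's built-in sqlite3 module. The table, the sample rows, and both function names are hypothetical. The two lookups behave identically on normal input, so a quick "does it work?" check passes either way.

```python
import sqlite3

# Hypothetical in-memory table and sample rows, for illustration only.
conn = sqlite3.connect(":memory:")
conn.execute("CREATE TABLE users (email TEXT, plan TEXT)")
conn.executemany(
    "INSERT INTO users VALUES (?, ?)",
    [("ada@example.com", "pro"), ("bo@example.com", "free")],
)


def find_user_unsafe(email):
    # Vulnerable: the input is pasted into the SQL text and can rewrite the query.
    query = f"SELECT email, plan FROM users WHERE email = '{email}'"
    return conn.execute(query).fetchall()


def find_user_safe(email):
    # Parameterized: the input is bound as a value and never parsed as SQL.
    query = "SELECT email, plan FROM users WHERE email = ?"
    return conn.execute(query, (email,)).fetchall()


attack = "' OR '1'='1"
print(len(find_user_unsafe(attack)))  # 2: every row leaks
print(len(find_user_safe(attack)))    # 0: no such email
```

Only hostile input separates the two versions, and ordinary feature testing rarely supplies it.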

Neglecting security isn't unique to AI-native projects. Bootstrapped startups in every era have delayed security work until late in the build, sometimes until the verge of production launch. A security review before any user touches your product is the minimum responsible threshold for releasing a minimum viable product into the world.

How Claude can help MVP stage founders

Define your architecture before you build

Before Claude Code writes a line of production code, use Claude to define and document the architectural decisions that will govern everything built in this stage: the patterns to follow, the dependencies to avoid, the tradeoffs being made and why. This output will serve as a focused architectural context document and establish the guardrails that Claude Code will operate inside.

Without this context, each session starts from scratch and Claude Code is forced to infer its own structural assumptions. Letting Claude Code build without guardrails produces a codebase that is functional but structurally incoherent, and iterating on or scaling an incoherent codebase wastes time and tokens. Sooner or later the structure gives way, forcing you to rebuild.

  • Exercise: Before opening Claude Code, open Claude and describe what you're building: the core problem it solves, the users it serves, and the scale you realistically expect in the next six months. Ask it to help you define the architectural principles that should govern your MVP build, the dependencies to avoid given your constraints, and the tradeoffs you're consciously accepting at this stage.

Next, save this output as CLAUDE.md markdown file(s) (opens in new tab). This is your architectural context document: the first artifact of your build, and the one every subsequent session depends on. CLAUDE.md files serve as project-level instructions for Claude Code, providing project-specific context and instructions that are automatically read by the Agent SDK when it runs in a directory. Functionally, they are persistent "memory" for your project.
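
A CLAUDE.md file is free-form markdown, so what follows is one possible shape rather than a required format. This small sketch turns the decisions from the exercise into a first draft. The section names, the sample product, its decisions, and the render_claude_md helper are all hypothetical.

```python
# Hypothetical decisions for an imaginary invoicing product; replace with your own.
DECISIONS = {
    "Problem and users": ["Freelancers lose track of unpaid invoices."],
    "Expected scale": ["Under 1,000 users in the next six months."],
    "Patterns to follow": ["All database access goes through one module."],
    "Dependencies to avoid": ["No message queue until load requires one."],
    "Accepted tradeoffs": ["Single region, because all pilot users are local."],
}


def render_claude_md(title, sections):
    """Hypothetical helper: one markdown heading and bullet list per section."""
    lines = [f"# {title}"]
    for heading, items in sections.items():
        lines += ["", f"## {heading}"]
        lines += [f"- {item}" for item in items]
    return "\n".join(lines) + "\n"


draft = render_claude_md("Invoice tracker", DECISIONS)
print(draft)
```

Recording the reason next to each tradeoff matters as much as the tradeoff itself, since it tells a later session when the decision is safe to revisit.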

Define and enforce your MVP scope

Zero-friction scope creep is one of the defining failure modes of AI-era MVPs. Just as you defined and documented your product's architecture, you need to define your MVP's scope before a single feature gets built.

Claude can help you create a scope document that describes what your MVP does, what it deliberately does not do, and what its feature amendment criteria are: the specific evidence from real users that would justify adding something new at this point.

When new feature ideas surface, and they surely will, use Claude to pressure-test whether each one is genuine signal from users or founder enthusiasm dressed up as product thinking.
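
Amendment criteria are easier to enforce when they are concrete enough to compute. Here is a minimal sketch, assuming you log each request along with whether the user said the gap blocks them from getting value. The Request record, the sample data, and the threshold of three users are assumptions; your own scope document should set the real number.

```python
from dataclasses import dataclass

MIN_BLOCKED_USERS = 3  # Assumed "critical mass"; take yours from the scope document.


@dataclass(frozen=True)
class Request:  # Hypothetical record of one feature request.
    user_id: str
    feature: str
    blocks_value: bool  # True if the user can't get value without the feature.


def meets_amendment_criteria(feature, requests, min_blocked=MIN_BLOCKED_USERS):
    # Count distinct blocked users, so one vocal user can't tip the decision.
    blocked = {r.user_id for r in requests if r.feature == feature and r.blocks_value}
    return len(blocked) >= min_blocked


requests = [
    Request("u1", "csv export", True),
    Request("u2", "csv export", True),
    Request("u3", "csv export", True),
    Request("u1", "dark mode", True),
    Request("u1", "dark mode", True),
    Request("u2", "dark mode", False),
    Request("u4", "dark mode", False),
]
print(meets_amendment_criteria("csv export", requests))  # True
print(meets_amendment_criteria("dark mode", requests))   # False
```

In the sample data, dark mode has more requests but only one blocked user, so it stays out of scope.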

Build your MVP with Claude Code

Once architecture and scope are defined, Claude Code becomes the primary MVP build tool. Use it to generate, test, debug, and iterate on your codebase, but treat each session as an execution of product decisions you have already made, not as an opportunity to throw in some new ones.

Start each Claude Code session by (1) revisiting your scope document and (2) making sure the model has your CLAUDE.md architectural context document. End each session by updating CLAUDE.md with any decisions the session surfaced. The goal is a codebase whose structure you can explain, not just a codebase that runs.

  • Exercise: Create a simple session template for your Claude Code work that includes the architectural context document, the specific task for this session, and any constraints or patterns to observe. At the end of each session, add a brief log entry to the context document that details what was built, what decisions were made, and what assumptions the session introduced. Five minutes of documentation per session is cheap insurance against architectural drift that compounds into an unmanageable codebase.
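
The template and log entry from this exercise might look like the sketch below. The wording, the log layout, both helper names, and the sample entry are assumptions, not a format Claude Code requires. The demo writes to a throwaway directory so it won't touch a real CLAUDE.md.

```python
import tempfile
from datetime import date
from pathlib import Path


def session_brief(task, constraints):
    """Hypothetical opening prompt: context, task, and constraints."""
    lines = ["Context: follow CLAUDE.md and the scope document.", f"Task: {task}"]
    lines.append("Constraints:")
    lines += [f"- {constraint}" for constraint in constraints]
    return "\n".join(lines)


def append_log_entry(path, day, built, decisions, assumptions):
    """Hypothetical closing step: append one entry without rewriting the file."""
    entry = (
        f"\n## Session {day.isoformat()}\n"
        f"- Built: {built}\n"
        f"- Decisions: {decisions}\n"
        f"- Assumptions: {assumptions}\n"
    )
    with path.open("a", encoding="utf-8") as handle:
        handle.write(entry)


brief = session_brief("Add password reset", ["No new dependencies"])

with tempfile.TemporaryDirectory() as tmp:
    context = Path(tmp) / "CLAUDE.md"
    context.write_text("# Project context\n", encoding="utf-8")
    append_log_entry(
        context,
        date(2025, 3, 3),
        built="Password reset flow",
        decisions="Reset tokens expire after one hour",
        assumptions="One email address per account",
    )
    log_text = context.read_text(encoding="utf-8")

print(brief)
print(log_text)
```

Because the context document is read every session, it helps to fold old log entries into the main sections periodically so the file stays short.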

Security review before any user touches it

As an AI-native startup founder, you are responsible for knowing what's in your codebase, understanding its potential exposure vectors, and not shipping obvious vulnerabilities to real users who are trusting you with their data.

Claude can do a useful first-pass security review of AI-generated code and will catch a meaningful fraction of common vulnerabilities. It's a good habit to build into the loop before shipping. It is not, however, a substitute for security tooling or, at higher stakes, a human reviewer. Founders who treat it as one are the ones who end up in the breach stories.

Claude Code Security goes further: it scans codebases for security vulnerabilities and suggests targeted patches for human review, surfacing issues that traditional methods often miss.

Note: At the time of this ebook's publication, Claude Code Security is a limited beta release, so check current availability before building it into your workflow.

  • Exercise: Before deploying to any real users, run your core application code through Claude with a specific brief: review for authentication and session handling, data exposure in API responses, input validation and injection risks, and dependencies with known vulnerabilities. Treat every item it surfaces as a required fix, not a suggestion. If Claude Code Security is available, run a full scan and apply the same standard to everything it flags.
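
One item in that brief, data exposure in API responses, is easy to miss because the page still renders correctly. As a rough illustration with a hypothetical user record and field names, compare returning everything except known secrets (a denylist) with returning only approved fields (an allowlist).

```python
# Hypothetical database row; reset_token was added after the endpoint shipped.
user_row = {
    "id": 7,
    "name": "Ada",
    "password_hash": "not-a-real-hash",
    "reset_token": "not-a-real-token",
}

PUBLIC_FIELDS = ("id", "name")  # Assumed allowlist for this endpoint.


def serialize_denylist(row):
    # Fails open: any newly added column is exposed by default.
    return {key: value for key, value in row.items() if key != "password_hash"}


def serialize_allowlist(row):
    # Fails closed: a column is exposed only after someone approves it.
    return {key: row[key] for key in PUBLIC_FIELDS}


print("reset_token" in serialize_denylist(user_row))   # True
print("reset_token" in serialize_allowlist(user_row))  # False
```

The allowlist is the safer default when later sessions can add columns that nobody remembers to hide.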

Build your measurement framework before launch

The founders who mistake early traction for product-market fit are typically the same ones who started tracking data after launch, using metrics chosen to confirm what was working rather than to surface what wasn't. The antidote is to establish your measurement framework before the first user shows up.

Use Claude to define which metrics matter for your specific product, what the benchmarks are, and what patterns in the data would constitute genuine product-market fit versus flattering noise. Specifically: set your retention benchmarks, your activation criteria, and your Day 7 and Day 30 targets before releasing your MVP.
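
Writing the metric down as code forces you to commit to a definition. This minimal sketch assumes "Day N retention" means active on exactly the Nth day after signup; some teams count "on or after" instead. The function name, the sample cohort, and the targets are hypothetical, not benchmarks.

```python
from datetime import date, timedelta

TARGETS = {7: 0.40, 30: 0.30}  # Assumed targets, fixed before launch.


def day_n_retention(signups, activity, n, today):
    """Share of eligible users active exactly n days after signup, or None."""
    offset = timedelta(days=n)
    # Skip users whose Nth day hasn't finished yet; they would skew the rate down.
    eligible = [user for user, day in signups.items() if day + offset < today]
    if not eligible:
        return None
    retained = sum(
        signups[user] + offset in activity.get(user, set()) for user in eligible
    )
    return retained / len(eligible)


# Hypothetical cohort: four January signups and one very recent signup.
signups = {user: date(2025, 1, 1) for user in ("a", "b", "c", "d")}
signups["e"] = date(2025, 2, 10)
activity = {
    "a": {date(2025, 1, 8), date(2025, 1, 31)},
    "b": {date(2025, 1, 8)},
}
today = date(2025, 2, 12)

for n, target in TARGETS.items():
    rate = day_n_retention(signups, activity, n, today)
    print(n, rate, rate is not None and rate >= target)
# 7 0.5 True
# 30 0.25 False
```

Whichever definition you choose, keep it fixed across cycles so the numbers stay comparable.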

Next, define what a false positive looks like for your specific product: signups without activation, revenue without retention, or initial enthusiasm without repeat usage, for example. When the data arrives, ask Claude to make the adversarial case against your own traction: what would a skeptic say about these numbers?
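
Each of those three false positives can be framed as a ratio that falls below a floor you committed to in advance. In the sketch below, the metric names, the floors, and the sample numbers are invented for illustration.

```python
# Assumed checks: (label, numerator, denominator, minimum acceptable ratio).
CHECKS = [
    ("signups without activation", "activated", "signups", 0.30),
    ("revenue without retention", "paying_retained", "paying", 0.70),
    ("enthusiasm without repeat usage", "repeat_users", "activated", 0.40),
]


def false_positive_flags(metrics):
    """Return the label of every check whose ratio is under its floor."""
    flags = []
    for label, part, whole, floor in CHECKS:
        # An empty denominator means there is nothing to judge yet.
        if metrics[whole] and metrics[part] / metrics[whole] < floor:
            flags.append(label)
    return flags


# Hypothetical launch month: a flattering headline of 500 signups.
snapshot = {
    "signups": 500,
    "activated": 90,
    "paying": 40,
    "paying_retained": 30,
    "repeat_users": 20,
}
print(false_positive_flags(snapshot))
# ['signups without activation', 'enthusiasm without repeat usage']
```

Any flags it raises make a good starting point for the skeptic's case.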

Manage discovery and user feedback logistics

Once real users are in the product, the operational layer expands fast. Claude Cowork handles the important-but-tedious work like building and maintaining user contact lists, running outreach sequences, scheduling feedback sessions, triaging bug reports, and tracking iteration cycles. The same MCP integrations that managed discovery logistics in the Idea stage apply here.

Keep a human in the collection loop for nuanced exploration of user feedback. When a user says, for example, "this is great but I wish it could also...," the comment requires interpretation: Is it a core need or a nice-to-have? Is it specific to this customer or representative of a segment? Is the missing feature the real problem, or is it something upstream in the onboarding? No tool can answer those questions for you.

  • Exercise: Configure Claude Cowork to run your MVP-stage feedback loop: draft outreach to your early user list, schedule feedback sessions, design a structured intake process for bug reports and feature requests, and write up a weekly synthesis of what's come in. Review the synthesis yourself first; after that, ask Claude to analyze the information and catch any significant points you may have overlooked.
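
Structured intake is what makes a weekly synthesis countable. The following is a tool-agnostic sketch of the idea, not a Claude Cowork configuration; the Feedback fields, the function name, and the sample items are all assumptions.

```python
from collections import defaultdict
from dataclasses import dataclass
from datetime import date, timedelta


@dataclass(frozen=True)
class Feedback:  # Hypothetical intake record.
    received: date
    user_id: str
    kind: str   # Assumed values: "bug" or "feature".
    topic: str


def weekly_synthesis(items, week_start):
    """Rank (kind, topic) pairs by how many distinct users raised them that week."""
    week_end = week_start + timedelta(days=7)
    users = defaultdict(set)
    for item in items:
        if week_start <= item.received < week_end:
            users[(item.kind, item.topic)].add(item.user_id)
    rows = [(kind, topic, len(ids)) for (kind, topic), ids in users.items()]
    # Most users first; ties fall back to alphabetical order.
    return sorted(rows, key=lambda row: (-row[2], row[0], row[1]))


inbox = [
    Feedback(date(2025, 3, 3), "u1", "bug", "login"),
    Feedback(date(2025, 3, 4), "u2", "bug", "login"),
    Feedback(date(2025, 3, 5), "u1", "bug", "login"),       # Repeat reporter.
    Feedback(date(2025, 3, 6), "u3", "feature", "export"),
    Feedback(date(2025, 3, 10), "u4", "feature", "export"),  # Following week.
]
print(weekly_synthesis(inbox, date(2025, 3, 3)))
# [('bug', 'login', 2), ('feature', 'export', 1)]
```

The counts tell you where to look first; deciding what the feedback means is still your job.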

Iterate toward evidence, not toward completeness

The MVP stage ends when you have genuine evidence of product-market fit, no matter how "finished" the product feels. Declaring that you've achieved it and are ready to move from the MVP stage to the Launch stage is ultimately a judgment call that combines founder intuition with collected evidence. There are some useful litmus tests, though:

  • The Sean Ellis test: Ask your active users, "How would you feel if you could no longer use this product?" If more than 40% answer "very disappointed," that's a meaningful indicator of product-market fit (PMF).
  • The effort test: Before product-market fit, retention requires constant intervention: frequent outreach, incentives, personal follow-up, and heroic amounts of founder energy spent keeping users engaged. After product-market fit, the product starts doing that work on its own. When users begin pulling instead of you pushing, that shift in effort is one of the clearest signals that something real has changed.
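
The first of these tests reduces to simple arithmetic. A minimal sketch follows: the 40% threshold comes from the test itself, while the function name, the other answer labels, the sample responses, and the 30-response minimum are assumptions.

```python
THRESHOLD = 0.40    # From the Sean Ellis test: more than 40%.
MIN_RESPONSES = 30  # Assumption: a guard against reading too much into tiny samples.


def sean_ellis(responses):
    """Return (share answering "very disappointed", whether the test is passed)."""
    if not responses:
        return 0.0, False
    share = responses.count("very disappointed") / len(responses)
    return share, len(responses) >= MIN_RESPONSES and share > THRESHOLD


# Hypothetical survey of 40 active users.
survey = (
    ["very disappointed"] * 18
    + ["somewhat disappointed"] * 14
    + ["not disappointed"] * 8
)
print(sean_ellis(survey))  # (0.45, True)
```

With 40 responses, each answer moves the share by 2.5 percentage points, so treat a narrow pass as encouraging rather than conclusive.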

Ultimately, no single data point confirms product-market fit. It's a pattern that has to hold across multiple iteration cycles before you can call it with confidence.
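
One way to keep yourself honest is to require that every benchmark hold for several consecutive cycles. In this sketch, the metric names, the benchmark values, the sample histories, and the three-cycle window are assumptions to adapt to your product.

```python
BENCHMARKS = {"day30_retention": 0.30, "very_disappointed": 0.40}  # Assumed floors.


def holds_across_cycles(history, benchmarks, cycles=3):
    """True only if the most recent cycles all meet every benchmark."""
    if len(history) < cycles:
        return False  # Not enough cycles to call it a pattern.
    return all(
        cycle[name] >= floor
        for cycle in history[-cycles:]
        for name, floor in benchmarks.items()
    )


# Hypothetical histories, oldest cycle first.
launch_spike = [
    {"day30_retention": 0.45, "very_disappointed": 0.50},
    {"day30_retention": 0.31, "very_disappointed": 0.42},
    {"day30_retention": 0.18, "very_disappointed": 0.35},
]
steady = [
    {"day30_retention": 0.31, "very_disappointed": 0.41},
    {"day30_retention": 0.33, "very_disappointed": 0.43},
    {"day30_retention": 0.34, "very_disappointed": 0.44},
]
print(holds_across_cycles(launch_spike, BENCHMARKS))  # False
print(holds_across_cycles(steady, BENCHMARKS))        # True
```

The launch spike has the best single cycle and still fails, which is the outcome you want from a check like this.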

Pivot when the evidence demands it

What if, even after investing all this work, you just can't seem to arrive at product-market fit? Results that don't confirm your starting direction are not failure; they're the system working. The MVP stage is designed to surface this information before you over-invest in the wrong answer.

When the data doesn't support your current product, use Claude to work through what that data is telling you. Options include:

  • Exploring alternative customer segments. Perhaps the users who aren't converting were never the right target to begin with. Often the right audience is already in your data, just underweighted.
  • Adjusting your product's value proposition. Maybe you have the correct audience but your MVP is just not resonating with them. An adjustment to onboarding, messaging, or core feature emphasis may fix this without changing what you've built.

Stay open to the possibility that the disconnect runs deep enough to require a more fundamental change.

  • Exercise: If you've completed three or more iteration cycles without meaningful movement toward your product-market fit benchmarks, use Claude to run a diagnostic before deciding what to do next. Feed it your retention data, your user feedback, and your original problem hypothesis, and ask it three questions:
    • Is there a segment in this data responding differently than the rest?
    • Is the gap between designed value and experienced value a positioning problem or a product problem?
    • What would have to be true for the current product to find genuine PMF, and is that scenario realistic given what you're seeing?

Let the answers determine whether you adjust, pivot, or return to the Idea stage.
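
You can get a head start on the first diagnostic question by splitting retention by segment before handing the data over. This is a minimal sketch; the segment names, the counts, the function name, and the minimum segment size are all hypothetical.

```python
from collections import Counter

MIN_SEGMENT_SIZE = 10  # Assumption: smaller groups are too noisy to rank.


def retention_by_segment(users, min_size=MIN_SEGMENT_SIZE):
    """Take (segment, retained) pairs; return (segment, size, rate), best first."""
    totals, retained = Counter(), Counter()
    for segment, is_retained in users:
        totals[segment] += 1
        retained[segment] += int(is_retained)
    rows = [
        (segment, size, retained[segment] / size)
        for segment, size in totals.items()
        if size >= min_size
    ]
    return sorted(rows, key=lambda row: row[2], reverse=True)


# Hypothetical data: a weak blended rate hides one strong segment.
users = (
    [("freelancer", True)] * 8 + [("freelancer", False)] * 72
    + [("agency", True)] * 12 + [("agency", False)] * 8
    + [("student", True)] * 3
)
print(retention_by_segment(users))
# [('agency', 20, 0.6), ('freelancer', 80, 0.1)]
```

In this sample, blended retention is about 22%, yet agencies retain at 60%. A result like that is a lead to investigate with interviews, not proof that a pivot will work.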