Same job, new rules
6 min readIn the AI era, the founder's job hasn't changed: find a real problem, build something that solves it, and scale it into a company that matters. What's changed is the path to get there. Across the four stages—Idea, MVP, Launch, and Scale—AI compresses quarters into weeks.
Validation cycles that used to take months now take afternoons. A working prototype no longer requires a co-founder with the right stack; it requires a clear problem and a few focused sessions with a coding agent. Launch readiness shifts from a pre-launch scramble to a continuous workstream. And at scale, the operational weight that used to force early hires into firefighting roles can increasingly be handed off to AI, freeing your team to focus on the judgment calls that become your moat.
The bottleneck is no longer what you can build, but what you choose to build.
Resources
Building with Claude
- Building AI Agents for Startups: Shares how startups use agents to become less founder-dependent as they scale.
- Claude Code docs: Takes builders from initial installation to advanced agentic workflows. Pro tip: start with the "How Claude Code works" overview.
- Claude Code best practices: Covers patterns that have worked inside Anthropic and across engineering teams, including context management, permissions, planning, and verification workflows.
- Using CLAUDE.md files: Walks through how to configure Claude Code for your specific codebase. Essential reading for MVP-stage founders setting up their development environment.
- Claude Code power user tips: Highlights workflow patterns from the Claude Code team itself, including parallel sessions and verification loops.
- Get started with Claude Cowork: Shows how teams can set up Claude Cowork and start using skills, plugins, and other features that scale its impact across your startup.
- Tutorials: claude.com/resources/tutorials offers a searchable list of hands-on walkthroughs for specific tasks.
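To give a feel for what configuring Claude Code for your codebase can look like, here is a minimal sketch of a CLAUDE.md file. It assumes a small Python project tested with pytest; the project description, directory names, and conventions are all hypothetical placeholders, not a recommended template.

```markdown
<!-- Hypothetical example: replace every command, path, and rule with your own. -->
# Project overview
Early-stage MVP: a small Python web service.

# Commands
- Install dependencies: `pip install -r requirements.txt`
- Run tests: `pytest`

# Layout
- `app/`: application code
- `tests/`: test suite

# Conventions
- Propose a short plan before changing more than one file.
- Run the tests after each change and fix failures before finishing.
```

Listing a test command gives the agent a way to check its own work, which ties in with the verification workflows covered in the best practices guide.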
Founder stories
- How three YC startups built their companies with Claude Code: Examines how HumanLayer (F24), Ambral (W25), and Vulcan Technologies (S25) used Claude to get prototypes to market fast and scale AI-powered platforms with agentic coding workflows.
- GC AI's founders used their domain expertise to build a responsive, Claude-powered legal platform for how in-house teams actually work: company-specific playbooks, cross-functional stakeholders, and variable risk tolerance thresholds.
- Carta Healthcare uses Claude to power its clinical abstraction platform, processing 22,000 surgical cases per year and reducing data abstraction time by 66%.
- Anything, powered by Claude and the Agent SDK, has helped 1.5 million users turn ideas into working software products without writing code, including a non-technical founder who built and is already selling a full recruiting platform. Anything's AI agent handles the full build so solopreneurs can double down on their domain expertise.
- Cogent is an applied AI lab building agents to automate critical enterprise security tasks. The startup uses Claude as the reasoning layer for agents that handle investigation, prioritization, and remediation across the full vulnerability lifecycle.
- Airtree uses Claude Cowork as the center of its operations infrastructure, uniting data that used to be scattered across a dozen different tools and teams. Now, when one person builds a workflow automation with skills, everyone in the organization can use it to clear the to-do items that never used to get done.
- Duvo builds AI agents that run procurement, supply chain, and category management processes across ERPs, supplier portals, spreadsheets, email, and even phone calls. Duvo is built entirely on Claude, using the Agent SDK to orchestrate workflows in which every API call runs under Anthropic's Zero Data Retention mode.
- Zingage is an AI agent platform that automates operations 24/7 for home-care agencies. The startup uses Claude's structured tool calling to orchestrate across an electronic medical record (EMR) system and multiple communication channels while safeguarding protected health information (PHI). It relies on Claude's contextual reasoning to build agents that deliver nuanced, patient-tailored outcomes rather than pattern-matching to the most common response.
- Kindora is an AI-powered platform created by a nonprofit executive who used Claude Sonnet to build a desperately needed tool for intelligently matching charities with funders. The platform filters thousands of matches down to the few worth pursuing, and its MCP connector lets nonprofits access its prospecting tools directly within Claude.
- Wordsmith was founded by a lawyer-turned-CTO to provide reliable AI-powered legal technology for in-house teams. Claude is the reasoning engine for Wordsmith's contract review, agreement drafting, and document review capabilities, and the startup's engineering team uses Claude Code to build and evolve the platform itself.
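The Zingage story pairs structured tool calling with safeguards for sensitive data. The sketch below shows one way those two ideas can fit together: the model requests a tool by name, and your code decides which fields it gets back. It is not Zingage's implementation. The `get_visit` tool, the in-memory record, and the field allowlist are hypothetical; only the shape of the tool definition and the `tool_use`/`tool_result` blocks follows Claude's tool use format, and no API call is made.

```python
import json

# Hypothetical tool definition that would be passed to the model.
TOOLS = [{
    "name": "get_visit",
    "description": "Look up the scheduling status of a home-care visit.",
    "input_schema": {
        "type": "object",
        "properties": {"visit_id": {"type": "string"}},
        "required": ["visit_id"],
    },
}]

# Hypothetical stand-in for an EMR, holding made-up data.
FAKE_EMR = {
    "v1": {"visit_id": "v1", "status": "unstaffed", "patient_name": "Jane Doe"},
}

# Assumption: scheduling tasks only need these fields.
ALLOWED_FIELDS = {"visit_id", "status"}


def get_visit(visit_id):
    """Return a visit record with every non-allowlisted field removed."""
    record = FAKE_EMR[visit_id]
    return {k: v for k, v in record.items() if k in ALLOWED_FIELDS}


HANDLERS = {"get_visit": get_visit}


def handle_tool_use(block):
    """Run the tool named in a tool_use block and build the tool_result reply."""
    result = {"type": "tool_result", "tool_use_id": block["id"]}
    try:
        output = HANDLERS[block["name"]](**block["input"])
        result["content"] = json.dumps(output)
    except (KeyError, TypeError):
        # Unknown tool, unknown visit, or bad arguments: return a generic error.
        result["content"] = "Tool call failed."
        result["is_error"] = True
    return result


# Example tool_use block, written by hand in place of a model response.
reply = handle_tool_use({
    "type": "tool_use",
    "id": "call_1",
    "name": "get_visit",
    "input": {"visit_id": "v1"},
})
print(reply["content"])
```

An allowlist fails closed: a new field added to the record stays hidden from the model until someone opts it in. It would be one layer among several in a real system that handles PHI.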
Startup support and opportunities
- Anthropic Startups Program: For startups working with Anthropic's VC partners, the program provides free API credits, the highest tier of publicly available rate limits, and invitations to exclusive founder events and workshops.
- Claude community: Forums and community spaces for builders.
- Live learning resources: Conferences, webinars, livestreams, and recordings.