19 min read

Scale stage

During the Scale stage, the founder's role shifts from builder to public-facing executive. The product is still central, but your day-to-day work is increasingly about the company itself. Your attention must expand to new activities like analyst briefings and IPO roadshows, even as you work to keep the structural advantage of a lean, AI-centered company.

Scale stage goals

The work of scaling technical infrastructure continues, now joined by the work of scaling the organization itself and maturing it into a business.

At the Scale stage, you're going from thousands of users to millions, and from one market to many. At every prior stage, you could feel your way through growth by staying close to users and adjusting course based on tight feedback loops and a healthy dose of founder instinct. Now the goal is systematic growth, sustained by mature organizational operations.

For an AI-native startup, the goal is a defensible moat built from accumulated depth: the expertise you've built into your product, its integration with the other tools and platforms your users rely on, and the proprietary data and workflows that have built up in your system. Founders who've been building consistently in one direction, on consistent infrastructure, now have something genuinely hard to replicate.

At this stage, public investors, analysts, regulators, enterprise procurement teams, and acquirers apply greater pressure and greater skepticism because the stakes are higher. Your product and org have to withstand external scrutiny, not just of what you've built, but of the governance, compliance posture, financial controls, and strategic narrative that surround it.

Scale stage exit criteria

The exit condition at Scale is no longer a single milestone but a threshold: the company sustains itself even as the founder steps back from running day-to-day operations. You've demonstrated systematic growth, built governance and compliance infrastructure that satisfies the most demanding external reviewers, and developed a solid answer to the question, "If a well-funded incumbent copied your product today, would your users stay?"

In practice, this threshold will typically take one of three forms: sustainable profitability at a scale that no longer requires external capital, IPO-readiness, or acquisition. All three require that your growth is systematic and auditable, your product moat stands up under scrutiny, and your organization is operationally mature and sustainable.

When this is true, congratulations are in order: your startup has gone from being a bet to being a business.

Scale stage challenges

Delegating the operational layer

The challenge: Scale-stage operational systems have to run reliably and sustainably without being babysat. For a founder who has been hands-on since day one, that transition can be as much a psychological challenge as a structural one.

Your Launch-stage work was creating the systems; at the Scale stage, it becomes (1) maturing those systems until they are fully trustworthy and (2) actually trusting them.

This is harder than it sounds. Even if you're a founder who delegates well, it's not always obvious what to hand off and what to keep on your plate. Hand off too much too fast, especially to AI-automated systems, and critical decisions get made without context that only you can provide. Hold on too long, though, and you become the bottleneck.

The fundamental challenge is identifying the institutional knowledge that lives only in the founder's head or in undocumented workflows, then codifying it into systems that are documented, auditable, and transferable.

Scaling technical operations

The challenge: Customers no longer evaluate only your product; they want to know that your organization can be a dependable infrastructure partner.

Technical challenges during the first three startup stages centered on the codebase: building the right solution without accruing technical debt, then hardening security and compliance for real users. At the Scale stage, the challenge becomes everything built around the codebase: the support infrastructure, documentation, and reliability guarantees that signal maturity.

Larger customers and institutional buyers want these in place before they'll sign a multi-year contract, and they'll hold you to them once they do. The same AI infrastructure that got you this far, though, can help you build dedicated support functions with defined response times, along with documentation that a new customer's engineering team can actually use.

Scaling organizational functions

The challenge: A Scale-stage company generally needs organizational infrastructure like hiring, payroll, accounting, and legal operations, regardless of how many people are running it.

At Launch, systematizing operations meant automating the workflows consuming founder attention. A Scale-stage startup needs a broader, and in some ways more consequential, set of operational functions, such as financial reporting, compliance monitoring, contract management, and customer support.

Building a GTM function

The challenge: Organic growth has a ceiling, and most Scale-stage founders hit it before they've ever had to build a real go-to-market function.

Growth in the Idea, MVP, and Launch stages often comes from founder-led selling, whether that's a well-timed Product Hunt post or personal relationships with early customers. Organic growth like this only goes so far, though, and most startups hit its limit at the Scale stage. Signs include flattening user curves, rising customer acquisition costs, and a pipeline that only moves when the founder is personally involved.
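
Those three signs can be checked against numbers you probably already track. Here is a rough sketch, assuming monthly totals and comparing the earlier half of the window to the later half. The field names, the 5% growth tolerance, the 50% founder-share limit, and the sample figures are all hypothetical, so swap in your own.

```python
from dataclasses import dataclass


@dataclass(frozen=True)
class Month:
    # Hypothetical fields; map these to your own reporting.
    new_customers: int
    acquisition_spend: float
    deals_closed: int
    founder_led_deals: int


def ceiling_signals(months, growth_tolerance=0.05, founder_share_limit=0.5):
    """Compare the earlier half of the window with the later half."""
    if len(months) < 2:
        raise ValueError("need at least two months of data")
    half = len(months) // 2
    early, late = months[:half], months[-half:]

    def added(period):
        return sum(m.new_customers for m in period)

    def cac(period):
        # Customer acquisition cost: spend divided by customers gained.
        return sum(m.acquisition_spend for m in period) / added(period)

    founder_share = sum(m.founder_led_deals for m in late) / sum(
        m.deals_closed for m in late
    )
    return {
        "flattening_growth": added(late) <= added(early) * (1 + growth_tolerance),
        "rising_cac": cac(late) > cac(early),
        "founder_dependent": founder_share > founder_share_limit,
    }


# Made-up numbers, for illustration only.
history = [
    Month(900, 45_000, 10, 8),
    Month(950, 50_000, 11, 9),
    Month(940, 61_000, 10, 9),
    Month(930, 66_000, 12, 10),
]
print(ceiling_signals(history))
```

Any one flag can be noise in a given quarter; all three together is a stronger hint that you've reached the ceiling.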

Scale-stage growth requires a dedicated growth engine that reaches new and broader audiences for your product. Most startup founders, though, have probably never run marketing, sales, or analyst relations programs before. A real GTM motion requires not just new systems and processes, but also a brand voice and a story for how you talk about your product. At this point in the startup lifecycle, you need that story to reach not only individual new users but also entire audiences like investors and enterprise buyers.

Fortunately, the GTM function doesn't have to be large to be effective, and the same AI infrastructure that built the product can help bring it to market.

How Claude can help Scale stage founders

In the early stages, founders use Claude as foundational infrastructure for the product itself: the research partner that helps validate the idea, the engineering team that designs and builds the prototype, and the AI operational layer that makes a single-founder startup possible. AI-native founders who reach the Scale stage can use Claude, Claude Code, and Claude Cowork to keep scaling the same way they built.

Handing off day-to-day tasks to Claude Cowork

Start the Scale stage with a clear-eyed view of where you most need to invest your time and attention, which can be hard for first-time founders to judge. Claude can help you build the list of things only you should be doing at this stage, such as product narrative decisions, board relationships, enterprise deals, and founder-to-founder conversations. Anything not on that list is a candidate for delegation or Claude Cowork automation.

  • Exercise: Use Claude to produce a bottleneck map of your current operational layer: every workflow, decision, and approval currently routed through you. Then ask Claude to extrapolate what happens to each one when you're unavailable for a week. The workflows that stall are the ones where you are still hands-on enough to derail progress. How do they map to the inventory of founder priorities and responsibilities you made with Claude?
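
One way to make the bottleneck map checkable is to write it down as data and simulate your absence. The sketch below assumes each workflow lists the people who can approve it (any one of them is enough) and the workflows it waits on. The workflow names, roles, and founder-only list are hypothetical placeholders.

```python
# Hypothetical map: any one approver can unblock a workflow.
WORKFLOWS = {
    "pricing_exceptions": {"approvers": {"founder"}, "depends_on": set()},
    "enterprise_quotes": {
        "approvers": {"sales_lead"},
        "depends_on": {"pricing_exceptions"},
    },
    "vendor_payments": {
        "approvers": {"founder", "finance_lead"},
        "depends_on": set(),
    },
    "board_updates": {"approvers": {"founder"}, "depends_on": set()},
}
FOUNDER_ONLY = {"board_updates"}  # assumed "only you should do this" list


def stalled(workflows, absent):
    """Return every workflow that stops, directly or via a dependency."""
    # Directly blocked: it needs an approver and all of them are away.
    blocked = {
        name
        for name, wf in workflows.items()
        if wf["approvers"] and wf["approvers"] <= absent
    }
    # Spread the stall downstream until nothing new is blocked.
    changed = True
    while changed:
        changed = False
        for name, wf in workflows.items():
            if name not in blocked and wf["depends_on"] & blocked:
                blocked.add(name)
                changed = True
    return blocked


to_fix = sorted(stalled(WORKFLOWS, {"founder"}) - FOUNDER_ONLY)
print(to_fix)  # ['enterprise_quotes', 'pricing_exceptions']
```

Note that enterprise quotes stall even though you never touch them directly. Indirect stalls like this are easy to miss when you only list your own approvals.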

Next, pressure-test whether the systems you've already built are actually ready to scale with the business.

  • Exercise: Use Claude to map your current workflows, and then ask it what happens to each one when you're unavailable for a week. The workflows that stall are the ones where handoff criteria, escalation paths, or exception handling still need tightening. Claude can help analyze the failure points and recommend appropriate fixes so you can update or replace Claude Cowork automations as necessary.
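
The three weak spots named in this exercise can also be linted automatically once your workflows are documented in a consistent shape. A minimal sketch, assuming each workflow is a record with one field per weak spot; the schema and the sample workflows are hypothetical and are not a Claude Cowork format.

```python
# Assumed schema: one field per weak spot named in the exercise.
REQUIRED = ("handoff_criteria", "escalation_path", "exception_handling")


def handoff_gaps(workflows, absent="founder"):
    """Map each workflow name to the issues likely to stall it."""
    gaps = {}
    for name, spec in workflows.items():
        # Absent or empty fields both count as missing.
        issues = [f"missing {field}" for field in REQUIRED if not spec.get(field)]
        path = spec.get("escalation_path") or []
        # An escalation path that reaches only the absent person is a dead end.
        if path and set(path) == {absent}:
            issues.append(f"escalates only to {absent}")
        if issues:
            gaps[name] = issues
    return gaps


# Hypothetical workflows.
documented = {
    "refunds": {
        "handoff_criteria": "under $500 and within 30 days",
        "escalation_path": ["support_lead", "founder"],
        "exception_handling": "hold and notify support_lead",
    },
    "contract_renewals": {
        "handoff_criteria": "standard terms only",
        "escalation_path": ["founder"],
    },
}
print(handoff_gaps(documented))
```

A check like this only catches what is missing on paper, so the review with Claude is still where you judge whether the documented rules are any good.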

Scale technical operations into enterprise-grade infrastructure

As you scale, buyers need reassurance that your product and your organization can be trusted as long-term infrastructure. Technical work inside the codebase continues as always, but now there is technical work around the codebase to handle, too.

The first step is to convert institutional knowledge into a system that scales. Use Claude to draft and maintain the written infrastructure that enterprise procurement expects to see, including product documentation, support playbooks, and SLAs.

In parallel, direct Claude Code to audit and harden the codebase against the specific reliability and security standards that enterprise contracts require, and to build out the technical support infrastructure that Discord-based community support never had to provide: logging, monitoring, incident response tooling, and the observability layer that makes SLAs actually enforceable.
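
To see why observability makes an SLA enforceable, it helps to turn an uptime promise into minutes: 99.9% over a 30-day window leaves 43.2 minutes of allowed downtime. The sketch below compares that budget with logged incidents. The 99.9% target, the 30-day window, and the incident times are assumptions; real contracts define their own window and exclusions, such as scheduled maintenance.

```python
from datetime import datetime


def downtime_budget_minutes(target, window_days=30):
    """Minutes of downtime an availability target allows per window."""
    return window_days * 24 * 60 * (1 - target)


def downtime_minutes(incidents):
    """Total outage time, merging overlaps so no minute counts twice."""
    total, covered_until = 0.0, None
    for start, end in sorted(incidents):
        if covered_until is not None and start < covered_until:
            start = covered_until  # skip the part already counted
        if end > start:
            total += (end - start).total_seconds() / 60
            covered_until = end
    return total


# Hypothetical incident log; the first two entries overlap.
incidents = [
    (datetime(2025, 6, 3, 10, 0), datetime(2025, 6, 3, 10, 20)),
    (datetime(2025, 6, 3, 10, 10), datetime(2025, 6, 3, 10, 30)),
    (datetime(2025, 6, 17, 2, 0), datetime(2025, 6, 17, 2, 8)),
]
budget = downtime_budget_minutes(0.999)  # assumed 99.9% target
used = downtime_minutes(incidents)
print(f"{used:.1f} of {budget:.1f} minutes used")  # 38.0 of 43.2 minutes used
```

Without reliable start and end times for each incident, neither you nor the customer can run this calculation.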

Claude Cowork then runs the operational layer of enterprise support itself: ticket routing, escalation workflows, documentation updates triggered by product changes, renewal tracking, and the reporting cadences that enterprise customer success relies on. Together, these three give a small team the support posture of a much larger organization, which is exactly what signing a multi-year enterprise contract requires you to demonstrate.
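
Ticket routing and escalation work best when the rules are explicit enough to automate. As a rough illustration in plain Python (not a Claude Cowork configuration), the sketch below assigns a queue by severity and escalates before the response target is missed. The severity levels, queue names, response times, and 75% escalation threshold are all hypothetical.

```python
from datetime import datetime, timedelta

# Hypothetical policy: severity -> (queue, first-response target).
POLICY = {
    "sev1": ("on_call", timedelta(hours=1)),
    "sev2": ("support_engineering", timedelta(hours=4)),
    "sev3": ("support", timedelta(hours=24)),
}
ESCALATE_AT = 0.75  # assumed share of the target allowed to elapse unanswered


def route(severity, opened_at, now, responded=False):
    """Pick a queue, a response deadline, and whether to escalate."""
    queue, target = POLICY[severity]
    at_risk = now - opened_at >= target * ESCALATE_AT
    return {
        "queue": queue,
        "respond_by": opened_at + target,
        "escalate": at_risk and not responded,
    }


opened = datetime(2025, 6, 3, 9, 0)
decision = route("sev1", opened, now=datetime(2025, 6, 3, 9, 50))
print(decision["queue"], decision["escalate"])  # on_call True
```

Escalating ahead of the deadline, rather than at it, leaves someone time to respond while the commitment can still be met.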

  • Exercise: Pick your three most demanding prospects or identify three ideal customers for your product that you'd love to sign. Ask Claude to produce a gap analysis: what documentation, SLAs, and support infrastructure would an enterprise procurement team at each of these accounts expect to see before signing a multi-year contract, and where do you currently fall short? Use the output to sequence the technical and documentation work across Claude Code and Claude Cowork.
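
Once the gap analysis is done, one simple way to sequence the work is to rank each missing item by how many target accounts it blocks. A small sketch under that assumption; the account names, requirements, and owner assignments are hypothetical, and the ranking ignores effort and deal size.

```python
from collections import Counter

# Hypothetical output of the gap analysis.
EXPECTED = {
    "account_a": {"uptime_sla", "audit_logs", "support_playbook"},
    "account_b": {"uptime_sla", "audit_logs", "renewal_reporting"},
    "account_c": {"audit_logs", "api_docs"},
}
IN_PLACE = {"api_docs", "support_playbook"}
OWNER = {  # assumed split of the work
    "audit_logs": "Claude Code",
    "uptime_sla": "Claude Code",
    "renewal_reporting": "Claude Cowork",
}


def sequence_gaps(expected, in_place):
    """Missing items, most widely blocking first; ties sorted by name."""
    blocked = Counter(
        item for needs in expected.values() for item in needs - in_place
    )
    return sorted(blocked.items(), key=lambda pair: (-pair[1], pair[0]))


for item, count in sequence_gaps(EXPECTED, IN_PLACE):
    print(f"{item}: blocks {count} account(s), owner {OWNER.get(item, 'unassigned')}")
```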

Build a real GTM function

Founder hustle got you this far, but scaling your startup requires creating and implementing an actual go-to-market strategy. AI can help you build, and then run, that complete GTM engine.

Claude can help you build foundational GTM resources from scratch: market segmentation, messaging architecture, analyst relations strategy, sales playbooks, and the metrics narratives that matter once you're talking to public investors, enterprise buyers, and Wall Street analysts. Each of these audiences has its own vocabulary and evaluates you against its own standards; Claude's job is to translate your product's value props into marketing that's relevant to each one.

Claude Cowork can then become your tactical execution layer: content pipelines, outbound sequences, analyst briefing logistics, newsroom and PR cadences, CRM hygiene, pipeline reporting, and the many recurring cycles that turn GTM strategy into actual commercial motion.

Where the GTM motion requires product marketing infrastructure (interactive demo environments, integration documentation, sandbox tenants, API references, technical one-pagers), Claude Code can build it for you. Buyers expect to evaluate your product technically, and at the Scale stage a Loom video and a sales deck no longer suffice. This is also the infrastructure that lets your GTM motion run asynchronously: a well-built demo environment moves deals forward while you're in board meetings.

Turning domain expertise and institutional knowledge into AI context

Many ultra-lean startup founders are building highly specific apps or tools for a real-world problem they've experienced or observed firsthand in a particular sector. Agentic AI now makes it possible for founders who have never written a line of code to turn their domain expertise into products that solve sophisticated problems. Claude, Claude Code, and Claude Cowork each play a part in converting founder knowledge into compounding product specificity.

Using Claude to capture, organize, and refine founder knowledge puts domain expertise somewhere the product can reach. Through extended conversations, projects, and memory, a founder can turn everything they know (industry jargon, regulatory gotchas, edge cases, frustrations, reasons why the obvious answers to this problem don't work) into structured, searchable context. Skills can then codify recurring workflows (e.g., "how I audit a commercial lease," "how I triage a patient intake form") into reusable routines Claude runs the same way every time. Over months, this becomes a proprietary knowledge base that a generalist AI tool doesn't have.

Externalizing your domain knowledge with Claude is especially valuable for encoding industry-specific edge cases into your product: a generalist AI medical billing tool breaks on 340B drug program claims, for example, but yours has specific logic for them. Claude Code helps you translate the common frustrations of professionals in your field into validation logic, prompt refinements, or an MCP integration with a niche industry system your competitors haven't heard of. As a result, your product's depth and breadth keep compounding in a way that competitors struggle to replicate.

  • Exercise: Identify one edge case a generic competitor would definitely get wrong in your vertical. Work with Claude Code to build a dedicated test case for it (not a unit test) based on a scenario you've actually seen. Every time a similar edge case surfaces, add it. Your test suite becomes a map of your moat.
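
As a sketch of what such a suite might look like, the example below borrows the 340B case. Each scenario records where it came from and runs through the product's top-level entry point rather than an internal helper. The claim fields, the `review_claim` function, and its routing rule are hypothetical stand-ins for your own product, not billing guidance.

```python
from dataclasses import dataclass


def review_claim(raw):
    """Hypothetical end-to-end entry point: normalize, check, route."""
    payer = raw["payer"].strip().lower()
    # Assumed rule: a 340B-purchased drug billed to Medicaid without a 340B
    # indicator is held for review as a possible duplicate discount.
    if raw["purchased_340b"] and payer == "medicaid" and not raw.get("flag_340b"):
        return "hold_for_review"
    return "submit"


@dataclass(frozen=True)
class Scenario:
    name: str
    seen_in: str  # where you actually ran into this case
    claim: dict
    expected: str


SCENARIOS = [
    Scenario(
        "340B drug billed to Medicaid with no indicator",
        "hypothetical: rejected batch at a pilot clinic",
        {"payer": " Medicaid ", "purchased_340b": True},
        "hold_for_review",
    ),
    Scenario(
        "same claim with the indicator set",
        "hypothetical: corrected resubmission",
        {"payer": "medicaid", "purchased_340b": True, "flag_340b": True},
        "submit",
    ),
]


def failing(scenarios, system):
    """Names of the scenarios a given system gets wrong."""
    return [s.name for s in scenarios if system(s.claim) != s.expected]


print(failing(SCENARIOS, review_claim))  # []
# A generic tool that submits everything misses the first scenario.
print(failing(SCENARIOS, lambda claim: "submit"))
```

Because scenarios are data, adding a new edge case means appending one record, and the `seen_in` field keeps the story behind each case attached to it.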

Compound accumulated user data into a defensible advantage

As users interact with your product, they generate behavioral signals (e.g., which outputs they accept and which they reject) that inform the product roadmap. Over time, you'll learn the specific patterns, preferences, and edge cases of your particular user base. This is what we mean by compounding value: each improvement makes the product more useful, which drives more usage, which creates more feedback, which drives more improvement.

This data is time-locked, context-specific, and impossible for a copycat to recreate: you simply can't buy the behavioral fingerprint of thousands of users who've been refining their workflows inside your product.

Claude can help audit whatever user interaction data you've collected, identify the highest-signal behavioral patterns within it, and design the feedback loop that turns ongoing usage into systematic model improvement.
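
A first pass at that audit can be as simple as acceptance rate per segment and output type. The sketch below assumes you log one accept-or-reject event per output and treats low acceptance at adequate volume as the signal worth chasing. The event shape, the minimum of 10 events, and the sample data are hypothetical.

```python
from collections import defaultdict


def weakest_patterns(events, min_events=10, top=3):
    """Rank (segment, output_type) pairs by acceptance rate, lowest first."""
    counts = defaultdict(lambda: [0, 0])  # key -> [accepted, total]
    for segment, output_type, accepted in events:
        tally = counts[(segment, output_type)]
        tally[0] += int(accepted)
        tally[1] += 1
    # Drop thin groups, where a rate says little.
    rates = [
        (key, accepted / total)
        for key, (accepted, total) in counts.items()
        if total >= min_events
    ]
    return sorted(rates, key=lambda pair: pair[1])[:top]


# Made-up events: (segment, output_type, accepted).
events = (
    [("legal", "summary", True)] * 18
    + [("legal", "summary", False)] * 2
    + [("legal", "redline", True)] * 6
    + [("legal", "redline", False)] * 14
    + [("finance", "redline", False)] * 3  # too few to rank
)
print(weakest_patterns(events))
# [(('legal', 'redline'), 0.3), (('legal', 'summary'), 0.9)]
```

Rerunning the same ranking after each change closes the loop: the rate for the pattern you targeted should rise.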

  • Exercise: Feed Claude a summary of your product's interaction data: what you've been collecting, how long you've been collecting it, and what you know about how users engage with your product over time. Ask it to identify the three highest-signal behavioral patterns in that data and design a feedback loop that turns each one into a systematic model improvement. Then ask it to help you draft a one-page moat narrative to inform product marketing: the story of how your data flywheel works, how long it's been spinning, and why a well-resourced competitor starting today couldn't replicate it in under two years.

Create workflow lock-in

Compounding data network effects make your product harder to replicate, but user workflow lock-in makes it harder to leave. The longer users run your product inside their daily operations, the more deeply it gets embedded in how they actually work. They've built automations on top of it, trained people to use it, and connected it to their data sources and other tools. The prompts they've developed, the workflows they've refined, and the outputs they've standardized have all been shaped around what your product does and how it does it. At this point, switching goes from a product decision to a full-scale operational project.

The first step in creating workflow lock-in is asking Claude to map your current customer base by integration depth. For each customer segment, identify what workflows they've built on top of your product and which integrations they depend on. This shows where your product is sticking, and where it needs to go deeper.
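
One possible shape for that map is a small set of depth tiers counted per segment. The three tiers, the field names, and the customer records in this sketch are assumptions; the useful part is agreeing on a definition of depth and applying it consistently.

```python
from collections import Counter, defaultdict


def depth(customer):
    """Assumed tiers, deepest first."""
    if customer["custom_builds"]:  # own code on your API, webhooks, or SDK
        return "builds_on"
    if customer["integrations"]:  # native integrations switched on
        return "integrated"
    return "surface"


def depth_by_segment(customers):
    """Count customers in each tier, grouped by segment."""
    table = defaultdict(Counter)
    for customer in customers:
        table[customer["segment"]][depth(customer)] += 1
    return {segment: dict(tiers) for segment, tiers in table.items()}


# Hypothetical customers.
customers = [
    {"segment": "enterprise", "integrations": ["crm"], "custom_builds": ["sync"]},
    {"segment": "enterprise", "integrations": ["crm"], "custom_builds": []},
    {"segment": "smb", "integrations": [], "custom_builds": []},
    {"segment": "smb", "integrations": [], "custom_builds": []},
]
print(depth_by_segment(customers))
```

A segment that sits mostly in the surface tier is where the product needs to go deeper.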

The more integrations you offer, the more surface area a customer has to construct workflows that rely on your product. Claude Code helps you quickly spin up native integrations with the data pipelines, project management tools, and other systems that your target users depend on. It can also build the APIs, webhooks, and SDKs that let customers not just use your product but build on top of it, which is the deepest form of lock-in.
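
Customers will only build on webhooks they can trust, which usually means being able to verify that a payload came from you. A minimal sketch of one common approach, HMAC-SHA256 over a timestamp plus the raw body; the signed format, the five-minute tolerance, and the secret and event shown here are assumptions.

```python
import hashlib
import hmac
import json


def sign(secret, timestamp, body):
    """Sender side: HMAC-SHA256 over '<timestamp>.<raw body>' (assumed format)."""
    message = f"{timestamp}.".encode() + body
    return hmac.new(secret, message, hashlib.sha256).hexdigest()


def verify(secret, timestamp, body, signature, now, tolerance_seconds=300):
    """Receiver side: reject stale deliveries and mismatched signatures."""
    if abs(now - timestamp) > tolerance_seconds:
        return False  # limits how long a captured request can be replayed
    # Constant-time comparison avoids leaking the signature through timing.
    return hmac.compare_digest(sign(secret, timestamp, body), signature)


secret = b"per-customer-secret"  # hypothetical; keep real ones out of source
body = json.dumps({"event": "report.ready", "id": 42}).encode()
sent_at = 1_700_000_000
signature = sign(secret, sent_at, body)

print(verify(secret, sent_at, body, signature, now=sent_at + 10))  # True
print(verify(secret, sent_at, body + b" ", signature, now=sent_at + 10))  # False
```

Shipping the verification step inside your SDK saves each customer from reimplementing it.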

  • Exercise: Ask Claude to help you build a workflow integration audit for your top ten customers. For each one, document the automations they've built, the integrations they depend on, the team workflows that run through your product, and your estimate of their switching cost. Then ask Claude to identify the patterns across the group: what types of integration create the deepest lock-in for your specific product, and what you could build or enable to deepen integration for customers who are currently at the surface.