The startup lifecycle, rebooted for 2026

AI is reshaping how startups are built. Founders who've never written a line of code are shipping production applications today, and the lean 10-person unicorn has gone from scrappy underdog story to deliberate plan of action.

In 2026, AI can write production code, conduct market research, synthesize competitive landscapes, draft investor materials, and automate operational workflows. Above all, it has leveled the playing field for who can launch a startup or build a product. Even experienced technical founders once faced steep learning curves when integrating the tools, platforms, and systems needed to bring an idea to life; AI has eradicated those curves.

In 2026, a good idea gets founders further than ever. Agentic coding compresses what used to take a team of engineers into work a founder can ship themselves.

Case in point: Y Combinator partner Jared Friedman says that today's YC startups build their codebases largely from AI-generated code. "A year ago, they would have built their product from scratch, but now 95% of it is built by an AI," he said. But you don't need to join a YC cohort to succeed: founders in 2026 treat AI as core technical and organizational infrastructure.

The traditional startup growth arc assumes that the path from idea to scale runs validate → raise → hire → build → raise again → grow → hire more → repeat. AI has erased the expectation behind that sequence: that each new phase in the startup lifecycle requires a bigger team, a different skill set, and a fresh funding round.

This playbook remaps the four core stages of the startup journey (Idea, MVP, Launch, and Scale) according to these new realities. We examine what each stage looks like when AI is core to your technical and organizational development, what the right tools are for each phase, and how founders using these tools are compressing timelines. If you're ready to map the shortest path between idea and exit, read on.