Chapter 02

What it means to be a founder is changing

Founders used to be defined by what they could do: technical founders wrote code, while non-technical founders ran business ops and closed deals. But the models, systems, and AI agents available to founders in 2026 have dissolved the wall between "people who can build" and "people with ideas worth building."

AI-native startups are fundamentally transforming what it means to be a founder. Now someone with no engineering background can build production software that brings their idea to life, while a technically adept founder with little business knowledge can easily produce a go-to-market strategy, a financial model, and a highly polished pitch deck.

Historically, founders spent the bulk of their time in execution mode: writing code, managing people, and handling day-to-day operational work. In an AI-native startup, the founder is much less an individual contributor and much more an orchestrator of agents: specialized AI assistants that can read files, run commands, execute code, and even browse the web. The founder's attention shifts up the stack toward higher-order work: generating ideas and directing the systems (AI agents, tools, and whatever small team exists) that carry those ideas out.
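
One way to picture the orchestrator role is as routing: the founder states each goal and the capabilities it needs, and the work goes to an agent that has them. Here is a minimal sketch of that idea. The Agent and Task types, the agent and tool names, and the "fewest tools wins" rule are all hypothetical illustrations rather than any product's API, and the agents are stubs with no model behind them.

```python
from dataclasses import dataclass
from typing import Callable


# Assumption: Agent, Task, and all names below are hypothetical.
@dataclass
class Agent:
    name: str
    tools: frozenset           # capabilities this agent is allowed to use
    run: Callable[[str], str]  # stub standing in for a real model call


@dataclass
class Task:
    goal: str
    needs: frozenset           # capabilities the task requires


def delegate(tasks, agents):
    """Return an (owner, result) pair for each task, in order."""
    results = []
    for task in tasks:
        # An agent qualifies only if it has every capability the task needs.
        capable = [a for a in agents if task.needs <= a.tools]
        if not capable:
            # No agent qualifies, so the goal stays with the founder.
            results.append(("founder", task.goal))
            continue
        # Assumed rule: prefer the qualifying agent with the fewest tools.
        agent = min(capable, key=lambda a: len(a.tools))
        results.append((agent.name, agent.run(task.goal)))
    return results


agents = [
    Agent("researcher", frozenset({"read_files", "browse_web"}),
          lambda goal: f"notes on: {goal}"),
    Agent("engineer", frozenset({"read_files", "run_commands", "execute_code"}),
          lambda goal: f"patch for: {goal}"),
]
tasks = [
    Task("size the market", frozenset({"browse_web"})),
    Task("fix the failing test", frozenset({"read_files", "execute_code"})),
    Task("decide what to build next", frozenset({"judgment"})),
]

assignments = delegate(tasks, agents)
for owner, result in assignments:
    print(f"{owner}: {result}")
```

In this toy setup, the research and coding tasks are delegated, while the decision about what to build next matches no agent and comes back to the founder.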

The most revolutionary result of treating AI as central infrastructure, though, is that it unblocks non-technical founders with subject matter expertise. When the founding pool expands beyond people with engineering backgrounds, you get startups built by people with radically different lived experiences, solving real problems that the traditional tech-founder pipeline never prioritized (or perhaps even noticed).

AI tool capabilities for lean startups

The traditional startup model assumed you needed to hire engineers to build, salespeople to sell, and ops people to run the business. Headcount was treated as a sign of organizational momentum and product maturity.

Early-stage startups in 2026 are radically different. They're extremely lean by design: often just the founder, alone or with a few others. By centering both technical and organizational development on AI as infrastructure, they can reach product validation, early revenue, or even profitability before scaling the team. AI helps a startup function like a much larger org in three areas in particular: research, agentic coding, and workflow automation for key business operations.

Conversational intelligence and research

Think: on-call expert for every domain

Consider everything a founder needs to know in the first year that they almost certainly don't know going in: How do you structure a cap table? What does a defensible product roadmap look like? What should be included in an enterprise software contract?

Early-stage questions like these all used to have the same answer: find someone who knows. For a bootstrapped or pre-seed founder, that could mean spending time gathering knowledge instead of building, or burning a chunk of early capital on a consultant. Now, founders have AI as an on-call expert across every conceivable domain:

  • Deep research: competitive analysis, market sizing, financial modeling
  • Document drafting: pitch decks, case studies, investor memos, PRDs, contracts
  • Strategic thinking partner: devil's advocate analysis, pre-mortems, scenario planning, roadmap optimization

Agentic coding

Think: the engineer who's always available, never blocked

Building software used to require a technical co-founder, a contract dev shop, or a long enough runway to hire an engineering team before you'd written a line of production code.

Agentic coding tools now allow every aspiring founder to describe what they want to build in plain language and direct AI to generate, test, debug, and refactor a production-grade codebase at the speed and scale of a full engineering team.
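
The generate, test, and debug steps can be sketched as a feedback loop in which each test failure becomes input to the next attempt. This is a simplified illustration, not a description of how any particular tool works: fake_model is a hypothetical stub with two canned answers in place of a real model, and the spec, the total_cents function, and the three-attempt limit are assumptions made for the example.

```python
from typing import Callable, Optional, Tuple


def run_tests(source: str) -> Optional[str]:
    """Return None if the code passes, otherwise a failure message."""
    namespace: dict = {}
    try:
        # Acceptable for this canned demo; real generated code needs a sandbox.
        exec(source, namespace)
        # Hypothetical check: 2 items at 500 cents plus 1 item at 250 cents.
        total = namespace["total_cents"]([(2, 500), (1, 250)])
    except Exception as error:
        return f"crashed: {error!r}"
    return None if total == 1250 else f"expected 1250, got {total}"


def build(spec: str,
          generate: Callable[[str, Optional[str]], str],
          max_attempts: int = 3) -> Tuple[str, int]:
    """Generate and test until the code passes; return it with the attempt count."""
    feedback = None
    for attempt in range(1, max_attempts + 1):
        source = generate(spec, feedback)  # generate, or revise after a failure
        feedback = run_tests(source)       # test
        if feedback is None:
            return source, attempt
    raise RuntimeError(f"needs human review: {feedback}")


def fake_model(spec: str, feedback: Optional[str]) -> str:
    """Hypothetical stub: a buggy first draft, then a fix once feedback arrives."""
    if feedback is None:
        # The first draft ignores quantity.
        return "def total_cents(items):\n    return sum(p for _, p in items)\n"
    return "def total_cents(items):\n    return sum(q * p for q, p in items)\n"


spec = "Add up an order given (quantity, price in cents) pairs."
code, attempts = build(spec, fake_model)
print(attempts)  # prints 2
```

In this sketch, the founder's leverage sits in the spec and the test, which together define what "working" means. The attempt limit hands the problem back to a person rather than looping forever.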

The timeline from "I have an idea" to "I have a product" is now measured in days, not months. The founder's role centers on what to build and why, while AI handles the construction of infrastructure that's ready for real users.

Workflow automation

Think: on-demand, automated ops team

Even when a founder can research like a consultant and build like an engineering team, a whole category of work beyond strategic planning and product development still has to get done: scheduling, updating the CRM, pulling weekly reports, keeping documentation current, publishing content, tracking compliance requirements, and managing the connective tissue between the tools and systems the company runs on. In a lean startup, this load falls mainly on the founder, and it's a significant tax on the time and attention that should be going toward higher-order decisions.

Workflow automation with AI tools takes that tax off the founder. Recurring operational tasks can be configured to run automatically, so that the CRM updates when a deal moves, a weekly report compiles itself, and product documentation stays in sync with product changes. And, crucially, Claude Cowork integrates with the interconnected systems a startup runs on (your project management tool, your communication stack, your data sources) without needing someone to build and maintain those integrations. In Day Zero startups, that someone would almost always be the founder.
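
The CRM, weekly report, and documentation examples share one shape: when something happens, a configured action runs. A minimal event-driven sketch of that shape follows. It does not describe how Claude Cowork works; the event names, the on and emit helpers, and the in-memory stand-ins for the CRM, docs, and reports are all hypothetical.

```python
from collections import Counter, defaultdict

# Assumption: plain Python containers stand in for real business systems.
crm = {}      # deal -> current stage
docs = {}     # feature -> documentation text
reports = []  # compiled weekly reports

handlers = defaultdict(list)  # event name -> actions to run


def on(event):
    """Hypothetical helper: register a function to run when `event` fires."""
    def register(action):
        handlers[event].append(action)
        return action
    return register


def emit(event, **details):
    """Hypothetical helper: run every action registered for `event`."""
    for action in handlers[event]:
        action(**details)


@on("deal_moved")
def update_crm(deal, stage):
    crm[deal] = stage  # overwrite the deal's previous stage


@on("product_changed")
def update_docs(feature, summary):
    docs[feature] = summary


@on("week_ended")
def compile_report():
    counts = Counter(crm.values())  # number of deals in each stage
    reports.append(", ".join(f"{s}: {n}" for s, n in sorted(counts.items())))


emit("deal_moved", deal="deal-1", stage="proposal")
emit("deal_moved", deal="deal-2", stage="proposal")
emit("deal_moved", deal="deal-1", stage="won")
emit("product_changed", feature="export", summary="Export now supports CSV.")
emit("week_ended")
print(reports[-1])  # prints "proposal: 1, won: 1"
```

The rules themselves are short. The costly part in practice tends to be what this sketch leaves out: connecting each event and action to a real external system and keeping those connections working.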

Timing and orchestration are everything

Founders who effectively harness AI's research, automation, and agentic coding capabilities can build a startup that operates with far more leverage than its headcount suggests. They also get to dedicate most of their time and attention to the work that actually matters.

None of this happens on autopilot; the founder orchestrating these AI tools needs to know how (and when) to apply them. The rest of this playbook explores the goals and challenges founders will encounter on the AI-native startup path, and how to apply AI tools effectively at each stage of the journey.

What it means to be a founder is changing - The founder's playbook: Building an AI-native startup | Claude by Anthropic